# Changelog

Each release gets a new version number in `.claude-plugin/plugin.json`; Claude Code offers an update only when that number changes.
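
A minimal sketch of that rule, assuming the number sits in a top-level `version` field. The helper `update_offered` is hypothetical and is not Claude Code's own code.

```python
import json


def update_offered(installed_manifest: str, published_manifest: str) -> bool:
    """Hypothetical helper: True when two plugin.json texts carry different numbers."""
    # Assumption: the release number is the top-level "version" field.
    installed = json.loads(installed_manifest)["version"]
    published = json.loads(published_manifest)["version"]
    # Only the number is compared; every other field is ignored.
    return installed != published
```

Under this rule, changes shipped without a new number are not offered as an update.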

## 1.0.0

- **A front door.** `/code-modernization:modernize` asks once what you want done, records it in `analysis/<system>/INTENT.md`, shows the steps ahead and gives the exact first command. `--source <path>` links the code so nothing has to be copied.
- **Same-stack version moves.** `modernize-uplift` catalogs what changes between two versions of the same technology, records a measured baseline and migrates one pilot unit, then the rest by playbook.
- **Independent proof.** `modernize-verify` re-runs the tests from a clean state, re-runs your own canary, tries inputs nobody has used and gives each module one verdict (PROVEN, PARTLY PROVEN or NOT PROVEN), computed by a script from files it parses itself.
- **People decide what only they can.** `modernize-review` records a person's verdict on each flagged rule; the plan, the build and the tests read it. A difference the proof finds is accepted once per input by a person, never by the tool.
- **Comparison that fits real output.** Floating-point output can be compared within a declared, justified tolerance; masks and approvals are listed in the result.
- **Proportional rule extraction.** The same rule found in several files is folded into one, and the number of rules scales with the size of the code.
- **A one-page report** (`REPORT.html`, works offline) with the proof, the rules, the map and a next step you can copy.
- **A live progress pane** (early access, terminal): the estate map, the rule review deck, the sign-off dialog and the proof at a glance.
- **Usage counts** (whole numbers only, can be switched off): which commands run, how far a system gets, what the plugin runs on (operating system, Python status, path problems on Windows), and which kinds of failure happen (Python missing, blocked by a permission rule, model errors, the plugin's own script errors). At session start, once per version and machine, the plugin also reports what it runs on. See the Telemetry section of the README.
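
The comparison and approval items above can be sketched together: a declared tolerance for floating-point values, masks, and differences accepted per input by a person. This is a minimal sketch, not the plugin's script. The function names, parameters, status words and result fields are hypothetical, as are three choices: the tolerance is relative, masks are regular expressions, and output is compared token by token.

```python
import math
import re

# Assumption: only tokens with a decimal point count as floating-point output.
FLOAT = re.compile(r"[-+]?\d+\.\d+(?:[eE][-+]?\d+)?")


def tokens_match(old: str, new: str, rel_tol: float) -> bool:
    """Hypothetical helper: floats match within tolerance, all else must be identical."""
    if FLOAT.fullmatch(old) and FLOAT.fullmatch(new):
        return math.isclose(float(old), float(new), rel_tol=rel_tol)
    return old == new


def compare(input_id, old, new, *, rel_tol, reason, masks=(), approved=frozenset()):
    """Hypothetical helper: compare the old and new output for one input."""
    # A nonzero tolerance must come with its justification.
    if rel_tol > 0 and not reason:
        raise ValueError("a tolerance needs a stated reason")
    # Assumption: masks are regexes, applied to both sides alike.
    for pattern in masks:
        old = re.sub(pattern, "<masked>", old)
        new = re.sub(pattern, "<masked>", new)
    old_tokens, new_tokens = old.split(), new.split()
    same = len(old_tokens) == len(new_tokens) and all(
        tokens_match(a, b, rel_tol) for a, b in zip(old_tokens, new_tokens)
    )
    if same:
        status = "match"
    elif input_id in approved:
        # `approved` holds input ids a person accepted; it is only read here.
        status = "accepted"
    else:
        status = "different"
    # The tolerance, masks and approval are listed in the result.
    return {
        "input": input_id,
        "status": status,
        "rel_tol": rel_tol,
        "reason": reason,
        "masks": list(masks),
        "approved": input_id in approved,
    }


# Illustrative values: the date is masked and the total differs in the last digit.
result = compare(
    "case-1",
    "run 2024-01-01 total 10.000001",
    "run 2025-06-30 total 10.000002",
    rel_tol=1e-6,
    reason="rounding differs between runtimes",
    masks=[r"\d{4}-\d{2}-\d{2}"],
)
print(result["status"])  # match
```

Whole numbers are compared exactly here, so a tolerance cannot hide an off-by-one count. A relative tolerance alone never matches a nonzero value against zero; output near zero would also need the `abs_tol` argument of `math.isclose`.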
