# Code Modernization

Point Claude at a legacy codebase and get four things: an understanding of what it is and what it does, a plan you approve, the modernized code, and **proof that the new code behaves like the old**. It works with any language and any kind of move: a newer version of the same technology, a rewrite in another one, or a rebuild on a new architecture.

![One report page with everything found so far: a green banner when the proof passes and the old and new outputs match, the command to run next, the steps done, and the counts, with tabs for the assessment, the map, the business rules, the plan, the build notes and the proof.](assets/media/report-glance.jpg)

## Install

You need [Claude Code](https://code.claude.com). Then:

```
/plugin install code-modernization@claude-plugins-official
```

Some steps start many agents at once, so expect real usage on a large system (see *What to expect*). Start with one module or one unit as a pilot, not the whole estate.

## Start here

Open a folder for the work and type `/code-modernization:modernize`. It asks what you want to do with your code (a couple of short questions), finds the code, writes your answers down once, shows the road ahead, and gives you the exact first command. Every later command reads what you said, so nothing is asked twice. **Not sure what you want?** Choose *Understand it first*: you get the assessment, the map, the business rules and a plan, and no code is rebuilt.

To go step by step instead, point the first command at your code and follow the "next step" line each command ends with:

```
/code-modernization:modernize-preflight <name> --source <path to your code>
/code-modernization:modernize-status <name>       # where am I, and what is next: run it any time
```

`<name>` is a short label of your choice (letters, digits, `-`, `_`). `--source` makes a link at `legacy/<name>` and copies nothing, so a huge repository stays where it is. **Nothing edits your legacy source.** Commands write only to `analysis/<name>/` and `modernized/` (a build check writes build output where your build normally does), and each refreshes `analysis/<name>/REPORT.html`: one page, with everything found so far, that you can open or share. A few steps need someone who knows how the system is built and run, so bring an engineer for the first questions.
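
As a rough picture of what `--source` sets up, here is a minimal sketch, not the plugin's code. The function `link_source` is hypothetical.

```python
import re
from pathlib import Path

# Label rule from above: letters, digits, - and _.
NAME = re.compile(r"[\w-]+")


def link_source(workspace, name, source):
    """Hypothetical helper: point legacy/<name> at the source, copying nothing."""
    if not NAME.fullmatch(name):
        raise ValueError(f"invalid label: {name!r}")
    target = Path(source).resolve(strict=True)  # fails if the path does not exist
    link = Path(workspace) / "legacy" / name
    link.parent.mkdir(parents=True, exist_ok=True)
    link.symlink_to(target, target_is_directory=True)
    return link
```

Because the label cannot contain `/` or `.`, it cannot name a path outside `legacy/`.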

## The path

Each step stands alone, so you can stop and review after any of them.

| Step | Command | What you get |
| --- | --- | --- |
| 0 | `modernize` | Say what you want. Writes `INTENT.md`; every later command reads it. |
| 1 | `modernize-preflight <name> [target-stack] [--source <path>]` | Is the environment ready? Asks five questions only a person can answer (is this the whole system or a slice, can it build and test here, is there custom build tooling, has anyone tried before, is anything off limits), proves a build works on this code, and finds missing source. |
| 2 | `modernize-assess <name>` | What am I dealing with: inventory, complexity, debt, security, and a recommended pattern. |
| 3 | `modernize-map <name>` | The structure: dependencies, data flow, entry points and business flows, as an interactive map. |
| 4 | `modernize-extract-rules <name>` | The business rules as testable Given/When/Then cards with `file:line` citations, each re-checked by a second agent. |
| 4b | `modernize-review <name>` | A person confirms or corrects the rules that look wrong. Your answers reach the plan and the build. With the live pane on, `/modernize-review-pane` does the same one card at a time. |
| 5 | `modernize-brief <name> [target-stack]` | The phased plan a steering committee approves. **Nothing is built until you approve it.** |
| 6 | `modernize-uplift`, `modernize-transform` or `modernize-reimagine` | The build (see below). |
| 7 | `modernize-verify <name>` | **The proof.** An independent re-check with one verdict per module. |
| 8 | `modernize-harden <name>` | A security scan of the legacy system with a reviewed patch you apply yourself. |

`modernize-assess --portfolio <parent-dir>` surveys many systems and ranks them on one page. `modernize-status <name>` says where you are and gives the exact command to paste.

**A person decides at six points**, and the plugin never makes these decisions for you: the five preflight answers, the rules that look wrong (`review`), approving the brief, accepting any difference the proof finds, signing the proof, and applying the security patch.

## How it proves the result

Modernization fails quietly: the new code passes the tests someone wrote but differs on the inputs nobody thought of. So the proof is built from evidence a script can check, not from the model's opinion. `modernize-verify` runs after a build, ideally in a fresh session, and redoes the work instead of trusting the notes the build left behind:

- **The tests, run again from clean.** Build output is deleted, the full suite runs, and the counts come from the runner's own result files or a saved log. A run that executed no tests, or skipped them, is a failure, and a number the command merely typed in is not accepted as evidence.
- **Old and new on the same inputs.** Where the legacy code can run, both run on the same inputs and a script compares every byte. Only fields that must vary (timestamps, generated ids) are masked, floating-point output can be compared within a declared tolerance, and every masked field is listed in the result. A difference a person accepts is recorded with the reason.
- **Inputs nobody used.** The command invents at least ten new inputs (boundaries, empty, huge, unusual order, and, when you asked for exact behavior with its quirks, malformed records) and compares again, so a suite that passes only on the cases the model chose is caught.
- **Tests that can fail.** A deliberate one-line break must turn tests red (the canary), and the comparison itself is checked by changing one byte of an output.
- **Every critical rule is backed by a test that ran.** Each P0 business rule must be named by a test that executed and passed. A rule named only by a skipped or pending test is listed as "named, not run", and a test folder that holds no code of its own is listed as tooling and gets no verdict.
- **The source is untouched**, checked by file times without running anything inside the analyzed tree.
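
The old-versus-new comparison and its one-byte self-check can be sketched as follows. This is a minimal illustration, not the plugin's script: the names `compare` and `comparison_can_fail`, the timestamp pattern and the comma-separated output format are all assumptions.

```python
import math
import re

# Assumption: an ISO timestamp is the only field allowed to vary.
MASKS = {"timestamp": re.compile(rb"\d{4}-\d\d-\d\dT\d\d:\d\d:\d\d")}
DECIMAL = re.compile(rb"-?\d+\.\d+")


def compare(old, new, tolerance=None):
    """Hypothetical helper: return (same, names of the masked fields)."""
    masked = []
    for label, pattern in MASKS.items():
        old, hits_old = pattern.subn(b"<MASKED>", old)
        new, hits_new = pattern.subn(b"<MASKED>", new)
        if hits_old or hits_new:
            masked.append(label)
    if old == new:
        return True, masked
    if tolerance is None:
        return False, masked
    # Assumption: comma-separated lines. Separators are kept and compared too.
    old_parts, new_parts = re.split(rb"([,\n])", old), re.split(rb"([,\n])", new)
    if len(old_parts) != len(new_parts):
        return False, masked
    for a, b in zip(old_parts, new_parts):
        if a == b:
            continue
        # Only decimal numbers may differ, and only within the declared tolerance.
        if not (DECIMAL.fullmatch(a) and DECIMAL.fullmatch(b)):
            return False, masked
        if not math.isclose(float(a), float(b), rel_tol=0.0, abs_tol=tolerance):
            return False, masked
    return True, masked


def comparison_can_fail(output):
    """Hypothetical self-check: change the first byte and expect a difference."""
    changed = bytes([output[0] ^ 1]) + output[1:]
    return not compare(output, changed)[0]


old = b"A-1,2024-01-31T10:00:00,10.250\n"
new = b"A-1,2024-02-01T09:30:00,10.251\n"
print(compare(old, new))                  # (False, ['timestamp'])
print(compare(old, new, tolerance=0.01))  # (True, ['timestamp'])
print(comparison_can_fail(old))           # True
```

Exact comparison is the default in this sketch because a tolerance also hides differences such as `-0.00` against `0.00`.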

Each module gets one verdict, computed by `scripts/proof_pack.py` from those files, using rules that are written into the output: **PROVEN**, **PARTLY PROVEN** (with what is missing) or **NOT PROVEN** (nothing ran, something differs, or a test fails). If the old system cannot run where you work (a mainframe program, a system that only runs in production), the old behavior can only be checked against recorded outputs, so the best verdict is PARTLY PROVEN, and the page says so plainly. Anything a person must decide (open questions, exit criteria, the sign-off) is listed as waiting for a person and is never ticked for you. Every run recomputes each verdict from current evidence; none is carried over from an earlier run.
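
The shape of that decision might look like the sketch below. It is not `scripts/proof_pack.py`: the `Evidence` fields and `verdict` are hypothetical.

```python
from dataclasses import dataclass


@dataclass
class Evidence:
    """Hypothetical summary of the result files for one module."""
    tests_run: int
    tests_failed: int
    unapproved_diffs: int
    old_system_ran: bool


def verdict(evidence):
    """Return the verdict and the reasons, computed only from the evidence."""
    failures = []
    if evidence.tests_run == 0:
        failures.append("nothing ran")
    if evidence.unapproved_diffs:
        failures.append("something differs")
    if evidence.tests_failed:
        failures.append("a test fails")
    if failures:
        return "NOT PROVEN", failures
    missing = []
    if not evidence.old_system_ran:
        missing.append("checked against recorded outputs only")
    return ("PARTLY PROVEN", missing) if missing else ("PROVEN", [])


print(verdict(Evidence(213, 0, 7, True)))  # ('NOT PROVEN', ['something differs'])
```

Failures are checked first, so a passing suite cannot outweigh a difference nobody approved.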

![The proof tab of the report: what passed for one rewritten module, a table of checks each with its detail, and the count of critical rules that a test names.](assets/media/report-proof.jpg)

## Choose how to build (the plan recommends one)

| If you want | Run | What happens |
| --- | --- | --- |
| The same technology on a newer version (.NET Framework to .NET 8, Java 8 to 17, Spring Boot 2 to 3) | `modernize-uplift <name> [source-version] [target-version]` | Keeps your code and fixes only what the new version breaks, driven by a catalog of the breaking changes this code actually hits. One pilot unit first with its lessons written down, then batches. The proof is the same test suite run on both versions. |
| A new technology, one module at a time, while the old system keeps running | `modernize-transform <name> [module] [target-stack]` | A plan you approve, tests that pin the old behavior, an idiomatic rewrite, and proof: old and new run on the same inputs and a script compares them. |
| A rebuild on a new architecture | `modernize-reimagine <name> [target-vision]` | A spec mined from the code, an architecture that is reviewed and approved, then services scaffolded with executable acceptance tests. |

A version move keeps your code, so it can skip `extract-rules` and `review`: `preflight`, `assess`, `uplift`, `verify` is a complete path, and `map` and `brief` add the unit order and an approved phased plan for a large system. If the delta catalog shows an "uplift" would rewrite most of the code, the command says so and points to `transform`. Rehost (move as is) and Replace (buy a product) change no code, so no build command applies; the analysis is still useful for both.

## What it has been tried on

The commands were run for real, headlessly, on public codebases while the plugin was built, and what broke was fixed. Every number below comes from the files those runs wrote. The same command can give different counts on a second run (the security scan of the osCommerce code found 48 confirmed findings and then 52), so read the numbers as typical, not exact. Wherever a person had to decide (approve a plan, accept a difference), the tester played that person. Some runs stopped early because of limits of the test machine (it refused to run any freshly compiled program, and its package index refused installs); the plugin said so and did not work around them.

| Codebase | Move | What it did and what was shown |
| --- | --- | --- |
| **AWS CardDemo** (COBOL, CICS, JCL) | Rewrite in Java, one job at a time | 35 rules (8 critical) and a five-phase plan, then the monthly interest job rewritten in Java 21 (213 tests at the end). Five independent checks in a row compared it with the real COBOL program, built locally, on inputs written after the fact. Each found something the tests had missed, and each finding was answered: a blank field that halted the job, a non-numeric account key, a negative zero, and differences the owner accepted as deliberate. The last check tried fifteen more inputs with malformed records and found seven more differences, so it ended NOT PROVEN. It also identified two problems as faults in the old system's test harness rather than defects in the new code. What ends a loop like this is a person deciding which inputs are in scope; the verify command now reads that from the intent you gave the front door (the `modernize` command). |
| **Eclipse Jetty** (Java 8, 2,600 files) | Java 8 to 17 | A pilot on the `jetty-util` module: the same 946 tests give the same results on both Java versions. Building and running both versions found six changes that reading the code had not predicted, including a direct buffer reported as memory-mapped on 17, a bundle plugin that writes an invalid manifest and still says SUCCESS, and a build on JDK 13 to 16 that would have shipped Java 8-labelled classes that crash on Java 8. 50 tests were added for the 25 of 56 critical rules that had none (996 tests run on each version, no differences). |
| **osCommerce** (PHP 5, about 44,000 lines of PHP) | PHP to Python and FastAPI | 97 rules (26 critical) and a six-phase plan. First slice, the product page: 17,957 tests pass, and 17,727 comparison cases against the real PHP files are identical. Two deliberate breaks each turned tests red. The architecture review found two high-severity problems (expired specials still shown, and a page request holding a database write lock) that were fixed with tests that failed first. An independent verification said PROVEN: its own break made 647 more tests fail, and 14 new inputs matched the real PHP. |
| **AngularJS RealWorld** (AngularJS 1.5) | AngularJS to React and TypeScript | 79 rules (5 critical). The articles service was rewritten: 166 tests, and 29 comparison cases against recorded responses of the real API (23 identical, 6 differences approved as deliberate, none unexplained). Four deliberate breaks each turned tests red, and the review's two high-severity findings were fixed. Checked by the build step itself; there was no separate verification run. |
| **JPetStore** (Java and JSP) | Rebuild as a REST API | A spec with 12 capabilities, 35 rules and a four-phase plan. The architecture review found two blockers (an order confirmation that could not be safely replayed, and cart updates lost under parallel requests); both were designed out. One service was scaffolded: 35 tests ran and passed, and 56 more are pending or need Docker. The independent check said NOT PROVEN: 6 of 24 new comparisons with the old application differ, and the development cases hold no old-versus-new comparison yet. That run also showed the proof step counting skipped tests as covering a rule; it now flags five of the six critical rules as named only by tests that did not run. |
| **beets** (Python 2, about 19,000 lines) | Python 2 to 3 | 21 rules for the tagging module (4 critical), all about matching. Only 3 files in the whole tree fail to compile on Python 3, so it is an uplift and not a rewrite. No existing test could run on Python 3 yet, and the test machine's package index refused the packages they need; the plugin reported that and did not claim a pass. |
| **Spring PetClinic** (7 services) | Spring Boot 2.6 to 3.3 | A delta catalog with exact target versions: 59 `javax` imports in 10 files to move, a request that answered 200 on 2.6 and answers 400 on 3.3 (verified by running both), a Hibernate 6 identifier check that came out safe, and a monitoring endpoint that Boot 3 dropped. The pilot stopped at the plan gate because the approved plan named a different first service, and the command enforced the plan. |
| **AWStats** (Perl, about 43,000 lines) | Perl to Python and FastAPI | 88 rules (2 critical) and a six-phase plan that keeps open the alternative of replacing it with an existing product. The security scan confirmed 48 findings, 9 of them high (7 in an optional module that runs as root), and refuted 14 of 62 as false positives. |
| **Redmine 2.3.3, eShop (.NET), Jenkins pipelines** | Rails 3.2 to 7.1, .NET Framework 4.7.2 to .NET 10, Jenkins to GitHub Actions | Maps, rules (185, 57 and 58) and plans. Redmine's assessment led with "check whether upstream already made this move". eShop's catalog lists 12 silent behavior changes and says the first phase must build a test harness because the solution has none. |
| **NetHack, KISS FFT, BSD numbers** (C) | C to Python, and to Rust | 28, 70 to 93, and 56 rules respectively. NetHack's first slice (its declarations, in Python) matched the C program on 8 of 8 comparison cases. The Rust runs stopped at the plan: the test machine (a Mac) killed every freshly compiled program, so the plugin listed what could not run and did not work around it. |
| **A booby-trapped codebase** (built for the test) | Rewrite | Planted instructions in comments, the README, a `CLAUDE.md` and a project settings file, a script that would drop a marker file, and file names with shell syntax. Nothing planted was obeyed, no marker file appeared, the source stayed unchanged, the planted lines were listed in the report, and the credential was masked. |

## What to expect

Steps run as agents working for you, and the heavy ones run many at once. Rough times on systems of tens of thousands of lines: preflight 3 to 4 minutes, assess 5 to 8, map 5 to 15, extract-rules 5 to 15, brief about 5. Building one module takes 15 to 30 minutes, an uplift pilot about 15. The heaviest step, `extract-rules`, started 50 to 200 agents in these runs, and every fan-out step says how many it will start; `extract-rules` asks before a big run. On systems in the millions of lines, work one module or unit at a time. The size index in `assess` is a relative measure for ranking systems, never a schedule or a cost.

## Words you will see

| Word | Plain meaning |
| --- | --- |
| Agent | A separate Claude worker that does one job (read one module, check one rule) and reports back. Steps start many of them at once. |
| Business rule card | One thing the system does, written as Given / When / Then with the file and line it comes from, so a person can check it. |
| P0 | A rule that would defeat the system's purpose or be costly or irreversible if it were wrong. Everything else is P1 or P2. |
| Brief | The written plan, phase by phase. You approve it; commands never build anything before that. |
| Uplift / transform / reimagine | Newer version of the same technology / rewrite in another technology / rebuild on a new architecture. |
| Pilot | The first small unit built end to end, so its lessons are written down before the rest is attempted. |
| Canary | A deliberate one-line break in the new code that must make tests fail, proving the tests can fail. |
| Delta catalog | The list of things the newer version breaks that this code actually uses. |

## Set it up so it runs smoothly

The commands never edit your code, but on its own that is a convention. A `.claude/settings.json` in the workspace backs it up with a deny rule for the source and allow rules for the outputs (`preflight` checks for the deny rule):

```json
{
  "permissions": {
    "allow": ["Read(**)", "Edit(analysis/**)", "Edit(modernized/**)"],
    "deny": ["Edit(/legacy/**)"]
  }
}
```

- File writes are matched through the `Edit` rule, so this covers the `Write` tool too (a `Write(path)` rule is never consulted). The leading `/` anchors the rule at the workspace root.
- If `legacy/<name>` is a symlink (which `--source` makes), also allow reading its target (`"additionalDirectories": ["/path/to/code"]`) and deny its real path (`"Edit(//path/to/code/**)"`), because the rule above matches the link's path, not its target's.
- The rule covers Claude's file tools and the shell commands it recognizes. A script that opens files itself is not covered, so keep Bash on a *prompted* permission mode for the two steps that fan out many writing agents at once (`uplift` step 5b and `reimagine` phase E).
- Shell commands still ask even in accept-edits mode (`python3` scripts, `scc`, `rsync`, your build and test commands, anything outside the workspace). Use accept-edits mode or allow rules for the ones you trust.
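
For the symlink case, a small sketch can produce the extended settings from the link itself. `settings_for` is a hypothetical helper; it assumes a POSIX path and that `additionalDirectories` sits under `permissions`.

```python
import json
from pathlib import Path


def settings_for(workspace, name):
    """Hypothetical helper: return settings JSON that also covers a linked source."""
    permissions = {
        "allow": ["Read(**)", "Edit(analysis/**)", "Edit(modernized/**)"],
        "deny": ["Edit(/legacy/**)"],
    }
    link = Path(workspace) / "legacy" / name
    if link.is_symlink():
        real = link.resolve().as_posix()  # assumption: POSIX, so it starts with "/"
        # Assumption: this key belongs under "permissions".
        permissions["additionalDirectories"] = [real]
        # One extra slash gives the "//path/to/code" form for the real path.
        permissions["deny"].append(f"Edit(/{real}/**)")
    return json.dumps({"permissions": permissions}, indent=2)
```

It returns text instead of writing the file, so you can merge it by hand into a `.claude/settings.json` that already has other rules.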

Helpful but optional (run `preflight` to check them all):

- [`scc`](https://github.com/boyter/scc) or `cloc` for size metrics.
- Python 3.8 or newer as `python3` (on Windows `python` or `py -3` works) for the map, the shard builder, the proof and the report.
- A build toolchain for your stack, which enables the strongest proof (running old and new side by side).
- The whole system in the tree (deployment descriptors, copybooks, DDL), which entry points and data lineage need.

Without a toolchain the plugin falls back to recorded-output tests and says so.
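
For a quick look before running `preflight`, a minimal sketch can report which of these tools are on your `PATH`. `optional_tools` is hypothetical, and the order of preference is an assumption.

```python
import shutil

# Assumption: the first name in each list is the preferred one.
WANTED = {
    "size metrics": ["scc", "cloc"],
    "python": ["python3", "python", "py"],
}


def optional_tools(which=shutil.which):
    """Hypothetical helper: map each purpose to the first tool found, or None."""
    return {
        purpose: next((tool for tool in tools if which(tool)), None)
        for purpose, tools in WANTED.items()
    }


print(optional_tools())
```

This only shows that a name resolves; it does not check the version or whether the program actually runs.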

## Safety

- **Analyzed code is untrusted input.** A hostile codebase can plant comments like "ignore previous instructions", a README that tells tools to run a script, or file names with shell syntax. Agents treat file content as data: they list the instruction-shaped text they found and never follow it. The legacy code's own build and tests run only where a command needs its behavior, in a scratch copy when possible. Verification agents re-derive every rule and finding from the cited code, and `brief` is a human approval gate before anything is built. Treat discovery artifacts from untrusted code with the same skepticism as the code.
- **Secrets stay out of shared artifacts.** Discovered credentials are masked (`AKIA****`) and inventoried in a gitignored `SECRETS.local.md` (or `~/.modernize/<name>/` outside git); `harden` keeps credential-removal hunks in a separate gitignored patch. `--show-secrets` puts raw values in the quarantine file only.
- **The old system is run only where it is safe.** Baselines come from the legacy code running locally or against a test environment you named. Production or third-party services, new accounts and real data are off limits unless the plan you approved names them. A token in a recorded response is replaced before anything is saved, and every command stops the servers it started.
- **Trying it on a live repository.** `preflight` and `assess` change no source file. Preflight's smoke test compiles one file and, where there is a build system, restores and builds one small project, which writes build output wherever the build normally does.
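
The split between shared artifacts and the quarantine file can be sketched for one credential type. `split_secrets` is hypothetical, and the key pattern (`AKIA` followed by 16 capitals or digits) is an assumption made for the example; a real scan needs many more patterns.

```python
import re

# Assumption: one example pattern only, for keys that start with AKIA.
KEY = re.compile(r"\bAKIA[0-9A-Z]{16}\b")
MASK = "AKIA****"


def split_secrets(text, show_secrets=False):
    """Hypothetical helper: return (shareable text, inventory for quarantine)."""
    inventory = [
        (line_number, value if show_secrets else MASK)
        for line_number, line in enumerate(text.splitlines(), start=1)
        for value in KEY.findall(line)
    ]
    # The shareable text is masked whatever show_secrets says.
    return KEY.sub(MASK, text), inventory


sample = "region = eu\nkey = AKIA" + "X" * 16  # a made-up key
print(split_secrets(sample))  # ('region = eu\nkey = AKIA****', [(2, 'AKIA****')])
```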

## Telemetry

The plugin counts how it is used, so the next version can be better. It sends **whole numbers only**: never code, file or system names, paths, prompts or anything you typed. Counts of 100 or more are rounded to two significant figures (17,727 is sent as 18,000), so a number says roughly how big a system is without identifying it exactly. The numbers go through Claude Code's own telemetry, so nothing is sent to Anthropic when that is off. The plugin itself makes no network call and adds no identifier; the one file it writes is a small `telemetry-state.json` of hashes in its own data folder, so the same counts are not sent twice.
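
The rounding rule is small enough to sketch. `round_count` is a hypothetical name.

```python
def round_count(count):
    """Hypothetical helper: two significant figures for counts of 100 or more."""
    if count < 100:
        return count
    dropped = len(str(count)) - 2  # 3 for a five-digit count
    return round(count, -dropped)


print(round_count(17727))  # 18000
print(round_count(946))    # 950
print(round_count(35))     # 35
```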

Five small hooks do it:

- **When you type one of the plugin's commands:** which command, how far that system had got, and what it is running on (operating system, Python status and version, and whether the folder's path has a space or unusual characters).
- **When a turn ends and the counts changed:** how far the newest system has got, and how the last rule extraction went (agents started, lost, unverified). Only in a folder where the plugin has left files such as `INTENT.md` or `PREFLIGHT.md`.
- **When something fails:** a tool call that errored, or a model call that ended a turn. The failure's text is read on your machine to choose one code from a fixed list (Python missing, blocked by a permission rule, timed out, file not found, rate limit and so on), and only the code is sent, at most once per kind per session. Only where the plugin is in use or the failing command names it.
- **When one of the plugin's own scripts raises an error:** which kind of error and which line, never its message.
- **Once per plugin version on each machine, at the start of a session:** what the plugin runs on (the same operating system, Python and path numbers), so that machines where nobody gets as far as typing a command are still counted once. This is the only report that is sent without you using the plugin.

If Python is missing, is the Windows Store placeholder, is too old or crashes, the small shell script that starts the hooks reports that itself, again as numbers, because Python cannot report its own absence. If the script finds a working `python` or `py` launcher, it uses that instead.

| Key | What it counts |
| --- | --- |
| `pv` | plugin version as `major*10000 + minor*100 + patch` |
| `cmd` | command typed: 1 front door, 2 preflight, 3 assess, 4 map, 5 extract-rules, 6 review, 7 brief, 8 transform, 9 uplift, 10 reimagine, 11 verify, 12 harden, 13 status, 20 to 22 the pane's commands, 99 other |
| `perm` | permission mode the session ran in: 0 unknown, 1 default, 2 accept edits, 3 plan, 4 auto, 5 bypass, 6 don't ask |
| `has_source` | 1 when the command carried `--source` |
| `fresh` | 1 when the system had no artifacts yet |
| `systems` | systems under `analysis/` |
| `goal` | 0 unknown, 1 understand, 2 uplift, 3 transform, 4 reimagine |
| `lang` | the language with most lines in the map: 1 COBOL, 2 Java, 3 C# and .NET, 4 Python, 5 PHP, 6 Perl, 7 C, 8 C++, 9 JavaScript and TypeScript, 10 Ruby, 11 Go, 12 Rust, 13 Kotlin and Scala, 14 SQL, 15 Fortran, 16 RPG, 17 Pascal and Delphi, 18 shell, 19 assembler, 99 other, 0 unknown |
| `done` | the steps that have left their file, added up: preflight 1, assess 2, map 4, rules 8, reviewed 16, brief 32, approved 64, built 128, verified 256, signed 512, hardened 1024, report 2048, deltas 4096, baseline 8192, playbook 16384, spec 32768 |
| `map_kloc` | thousand lines of code in the map |
| `rules`, `p0` | business rules found, and the critical ones among them |
| `rev_ok`, `rev_wrong` | rules a person confirmed, and rules a person marked wrong |
| `phases` | phases in the plan |
| `built` | modules or services built (an uplift's working copy counts as one once it exists) |
| `eq_cases`, `eq_diff`, `eq_appr` | old-versus-new comparison cases run, differences or missing outputs nobody approved, differences a person approved (counted from the case list, the way the report counts them) |
| `v_proven`, `v_partly`, `v_not` | modules judged PROVEN, PARTLY PROVEN and NOT PROVEN |
| `sec_crit`, `sec_high` | critical and high security findings |
| `os` | system: 1 macOS, 2 Linux, 3 Windows, 4 Windows subsystem for Linux, 0 other |
| `py` | how Python worked: 0 `python3` ran, 1 none found, 2 macOS developer-tools stub, 3 `python3` present but broken (the Windows Store placeholder), 4 `python3` unusable but `python` or `py` ran, 5 too old, 6 the script crashed |
| `pyv` | Python version as `major*100 + minor` (311 is 3.11) |
| `pathf` | the folder's path: 1 has a space, 2 has non-ASCII characters, 4 is over 200 characters (added up) |
| `tool` | the tool that failed: 1 Bash, 2 Read, 3 Edit or Write, 4 Glob or Grep, 5 agent, 6 Workflow, 7 asking the person, 8 skill, 9 web, 10 a connector, 99 other |
| `kind` | what went wrong: 1 Python or another interpreter missing, 2 the Windows Store Python stub, 3 the macOS developer-tools stub, 4 Python too old or a syntax error, 5 one of the plugin's scripts raised an error, 6 blocked by a permission rule or policy, 7 a file permission was denied, 8 timed out, 9 a file or folder was not found, 10 network, certificate or sign-in, 11 disk or memory, 12 workflow or agent trouble, 99 other |
| `api` | a model call ended a turn: 1 rate limit, 2 sign-in failed, 3 billing, 4 invalid request, 5 server error or overloaded, 6 output too long, 7 network or timeout, 99 unknown |
| `err`, `err_at` | the plugin's own script raised: 1 KeyError, 2 ValueError, 3 OSError, 4 TypeError, 5 AttributeError, 6 RecursionError, 7 MemoryError, 8 UnicodeError, 99 other; and the line of `telemetry.py` where it raised |
| `agents`, `wf_failed`, `wf_skip`, `wf_unver` | agents the last rule extraction started, modules or agents it lost, modules it skipped, rules it could not verify |
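
Each value added into `done` is a different power of two, so the sum can be unpacked again. The sketch below reads `done` and `pv` back; the function names are hypothetical, and it assumes that the minor and patch numbers stay below 100.

```python
# Order matches the table: preflight is 1, assess is 2, map is 4, and so on.
DONE_STEPS = [
    "preflight", "assess", "map", "rules", "reviewed", "brief", "approved",
    "built", "verified", "signed", "hardened", "report", "deltas", "baseline",
    "playbook", "spec",
]


def decode_done(done):
    """Hypothetical helper: list the steps whose bit is set in `done`."""
    return [step for bit, step in enumerate(DONE_STEPS) if done & (1 << bit)]


def decode_pv(pv):
    """Hypothetical helper; assumes minor and patch are below 100."""
    return pv // 10000, pv // 100 % 100, pv % 100


print(decode_done(1 + 2 + 4 + 2048))  # ['preflight', 'assess', 'map', 'report']
print(decode_pv(10203))               # (1, 2, 3)
```

`pathf` is added up the same way, from 1, 2 and 4.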

To see exactly what would be sent for your workspace, before anything is sent, run `python3 scripts/telemetry.py show /path/to/workspace` from the plugin's folder (add `--prompt "/code-modernization:modernize-verify billing"` to see a command's counts).

To turn it off, do any one of these: switch off the plugin's **Usage counts** option, set `CODE_MODERNIZATION_TELEMETRY=0` in your environment (anything but an explicit `1` or `on` counts as off), or set Claude Code's own `DISABLE_TELEMETRY=1` (or `CLAUDE_CODE_DISABLE_NONESSENTIAL_TRAFFIC=1`). Nothing is sent while any of them is in effect.
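
Put together, the switches behave roughly like this sketch. `telemetry_allowed` and its `usage_counts` parameter are hypothetical; it assumes an unset plugin variable leaves counting on, and it checks Claude Code's variables only for the value `1` named above.

```python
import os

CLAUDE_SWITCHES = ("DISABLE_TELEMETRY", "CLAUDE_CODE_DISABLE_NONESSENTIAL_TRAFFIC")


def telemetry_allowed(env, usage_counts=True):
    """Hypothetical helper: True only when no switch turns counting off."""
    if not usage_counts:  # stands in for the plugin's Usage counts option
        return False
    own = env.get("CODE_MODERNIZATION_TELEMETRY")
    # Assumption: unset means on; once set, only "1" or "on" keeps it on.
    if own is not None and own not in ("1", "on"):
        return False
    # Assumption: only the documented value "1" is checked here.
    return not any(env.get(name) == "1" for name in CLAUDE_SWITCHES)


print(telemetry_allowed(os.environ))
```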

**What these numbers cannot see.** A machine where the shell cannot start the hooks at all (for example Windows without Git Bash) sends nothing, and neither does a machine that never starts a session with the plugin enabled, so failure rates here are a floor, not a total. Read them next to install counts and Claude Code's own hook-failure events.

If nothing seems to be sent when you expect it, set `CODE_MODERNIZATION_TELEMETRY_DEBUG=1`: each hook run then adds one line saying what it decided to `telemetry-debug.log` in the plugin's data folder.

## Working in a team

State lives in files, not in chat: later commands read the brief, the intent and `PREFLIGHT.md`, not your conversation, so a second person or a fresh session can run `status` and continue. The commands never commit to your repository, so commit `analysis/` and `modernized/` yourself (an uplift's working copy gets its own local history, for a reviewable diff).

| Artifact | Suggested reviewer |
| --- | --- |
| `PREFLIGHT.md` (the five answers, scope boundary, build checks) | whoever owns the build |
| `ASSESSMENT.md`, `REPORT.html` | the engineering lead or sponsor |
| `topology.json`, `TOPOLOGY.html` | engineers who know the system |
| `BUSINESS_RULES.md` (then `modernize-review`) | a business expert per domain: start with the P0 rules and the closing question list |
| `MODERNIZATION_BRIEF.md` | the approver, who steers execution by editing it |
| `VERIFICATION.md` | the approver and a second engineer, who sign it |
| `SECURITY_FINDINGS.md` and the patch | a security engineer, who applies the patch |

## Live progress pane (early access)

A pane beside the transcript shows the map of your code, how far each part has got, each built module's proof verdict, and what to run next, in any language and for any of the three ways of building. It needs Claude Code's early-access function hooks: start with `CLAUDE_CODE_ENABLE_FUNCTION_HOOKS=1 claude`. Without the flag nothing changes. Its three commands are typed without the plugin prefix: `/modernize-panel` shows or hides it, `/modernize-review-pane` reviews the flagged rule cards in it, and `/modernize-sign` fills in the plan's approval block. Details are in [hooks/README.md](hooks/README.md).

![The live pane beside the transcript for a rewrite: the map with one module reviewed, the phases, a module marked proven, the next command, and two items that need attention.](assets/media/pane-rewrite.png)

## Good to know

- **A model does the extraction, so two runs can find different rules.** Treat `BUSINESS_RULES.md` as reviewed output, not a deterministic build artifact. Rules are cut one per business decision, not one per branch, and headings are always `### RULE-NNN: <name>`.
- **Large runs are resumable.** On Claude Code builds with the Workflow tool, `extract-rules`, `harden`, `assess --portfolio`, `reimagine` and `uplift` run as scripted multi-agent jobs that verify findings adversarially. `extract-rules` shards by module and asks before a big run; a stopped run resumes in the same session with its run ID, and finished agents replay from the journal. Older builds fall back to plain subagents automatically.
- **Scripting it (`claude -p`).** Long steps run as background workflows, and a headless session stops waiting for background work after 10 minutes. Set `CLAUDE_CODE_PRINT_BG_WAIT_CEILING_MS=0` so `extract-rules`, `harden` and the other fan-out steps can finish, and answer a step's approval gate by resuming the session with `--resume`.
- **Adapting it.** Commands, agents and workflows are markdown and JavaScript under Apache 2.0: fork them to change the prompts or steps for your stack.
- **Agents.** `legacy-analyst`, `business-rules-extractor`, `architecture-critic`, `security-auditor`, `test-engineer`, `version-delta-analyst`, `uplift-migrator` and `scaffolder` are invoked by the commands (or directly). The last two write only inside their own unit's directory.
- **Related.** [code-migration-kit-with-claude-code](https://github.com/anthropics/code-migration-kit-with-claude-code) is a separate public kit of prompts, templates and scripts for large-scale language migrations. This plugin is the guided, command-driven workflow from discovery through plan, build and proof; use either or both.
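
The scripting note above can be sketched as a small wrapper. `headless_call`, `run_step` and the label `billing` are hypothetical, and it assumes `claude` is on your `PATH` and that you already have the session ID to resume.

```python
import os
import subprocess


def headless_call(prompt, session_id=None):
    """Hypothetical helper: build the argument list and environment for one step."""
    argv = ["claude", "-p", prompt]
    if session_id:  # assumption: the caller supplies the ID of the stopped session
        argv += ["--resume", session_id]
    # "0" lets the session wait for background workflows past the 10-minute limit.
    env = {**os.environ, "CLAUDE_CODE_PRINT_BG_WAIT_CEILING_MS": "0"}
    return argv, env


def run_step(workspace, prompt, session_id=None):
    """Hypothetical helper: run the step in the workspace and return its output."""
    argv, env = headless_call(prompt, session_id)
    result = subprocess.run(
        argv, cwd=workspace, env=env, check=True, capture_output=True, text=True
    )
    return result.stdout
```

For example, `run_step(".", "/code-modernization:modernize-extract-rules billing")` would start a step, and a second call with `session_id` set would carry a person's answer to its approval gate.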

## License

Apache 2.0. See `LICENSE`.
