---
description: What am I dealing with? Inventory, complexity, debt, security and a recommended modernization pattern
argument-hint: <system> [--show-secrets] | --portfolio <parent-dir>
arguments: system
---

**Mode.** If `$ARGUMENTS` starts with `--portfolio`, run **Portfolio mode** on the
directory that follows. Otherwise run **Single-system mode** on `$system`, the
first token. Flags go after it (`<system> --show-secrets`): a flag in first place
would be read as the system name.
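
The mode rule can be sketched as follows. `parse_arguments` and the keys it returns
are hypothetical names, and shell-style tokenizing with `shlex` is an assumption
about how the argument string splits.

```python
import shlex


def parse_arguments(arguments):
    """Hypothetical helper: split the raw argument string into mode, target, flags."""
    tokens = shlex.split(arguments)  # assumption: shell-style quoting
    if not tokens:
        raise ValueError("expected <system> or --portfolio <parent-dir>")
    if tokens[0] == "--portfolio":
        if len(tokens) < 2:
            raise ValueError("--portfolio needs a parent directory")
        return {"mode": "portfolio", "target": tokens[1], "show_secrets": False}
    # The first token is the system name, even when it looks like a flag.
    return {
        "mode": "single",
        "target": tokens[0],
        "show_secrets": "--show-secrets" in tokens[1:],
    }
```

Under this reading, `--show-secrets billing` assesses a system named
`--show-secrets` and leaves the flag off.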

In Single-system mode the code is `legacy/$system`, often a symlink to where it
really lives: say where it points (`readlink legacy/$system`) in one line before you
start. If `legacy/$system` does not exist, stop and say so: nothing can run without
the code, and the fix is
`/code-modernization:modernize $system --source <path to the code>`. In either mode,
run every subagent in the foreground and wait for its result: never end your turn
while one is still running.
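
A minimal sketch of that location check. `describe_code_location` and its `root`
parameter are hypothetical, and treating a dangling symlink as missing code is an
assumption.

```python
import os


def describe_code_location(system, root="legacy"):
    """Hypothetical helper: return a one-line description of where the code lives."""
    path = os.path.join(root, system)
    # os.path.exists follows links, so a dangling symlink counts as missing
    # (assumption: that case should stop the run too).
    if not os.path.exists(path):
        raise FileNotFoundError(
            f"{path} does not exist; run /code-modernization:modernize "
            f"{system} --source <path to the code>"
        )
    if os.path.islink(path):
        return f"{path} -> {os.readlink(path)}"
    return f"{path} (not a symlink)"
```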

---

# Portfolio mode (`--portfolio <parent-dir>`)

Sweep every immediate subdirectory and produce a heat-map a steering committee
can use to sequence a multi-year program.

If the **Workflow tool** is available (this command is your authorization),
list the subdirectories first (`ls -d <parent-dir>/*/ | xargs -n1 basename`),
because the workflow script has no filesystem access. Tell the user the count
(30 systems means 30 agents), then run the workflow, which starts one survey agent
per system.

Call the workflow by name (the plugin registers it). If the tool does not know the
name, pass `scriptPath: "${CLAUDE_PLUGIN_ROOT}/workflows/portfolio-assess.js"` instead:

```
Workflow({
  name: "code-modernization:modernize-portfolio-assess",
  args: { parentDir: "<parent-dir>", systems: ["<sub1>", "<sub2>", ...] }
})
```

Each agent returns a metrics row and the workflow computes the COCOMO index in
code, so every row uses the same formula. If the session dies mid-sweep,
relaunch with `resumeFromRunId` and finished systems return from cache. Without
the Workflow tool, gather the same row per system yourself.
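
One way to build the `args` object for the workflow call, as a sketch.
`portfolio_args` is a hypothetical helper; skipping hidden directories mirrors what
the `*/` glob does by default, and the alphabetical order is an assumption.

```python
from pathlib import Path


def portfolio_args(parent_dir):
    """Hypothetical helper: collect immediate subdirectories as the systems list."""
    systems = sorted(  # assumption: alphabetical order is fine
        entry.name
        for entry in Path(parent_dir).iterdir()
        # is_dir follows symlinks; dot-directories are skipped, as with the glob.
        if entry.is_dir() and not entry.name.startswith(".")
    )
    return {"parentDir": parent_dir, "systems": systems}
```

The length of `systems` is the agent count to report. This version also keeps
directory names with spaces intact, which `xargs` splits by default.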

Collect these metrics per system:

- SLOC and dominant language (`cloc --csv`, else `scc`, else `find` + `wc -l`)
- file count
- complexity, measured one way for every system: `scc`'s per-file complexity summed
  and divided by KSLOC (thousands of SLOC), plus the most complex single file;
  without `scc`, count decision keywords the same way everywhere
- dependency freshness (the manifest's age or its pinned-version count)
- documentation coverage (source files whose opening comment describes the file,
  not just a license, and whether architecture docs are present)
- the COCOMO index, `2.94 × KSLOC^1.10`

**The index is a relative size measure for ranking systems, never a timeline or a
cost** (it assumes human-team productivity): label the column "index" and never
print person-months, a date or a duration.
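
The size and complexity arithmetic can be sketched as below, assuming per-file
results are already collected as `(path, code_lines, complexity)` tuples. That input
shape, the function names, the row keys and the rounding are hypothetical; only the
formulas come from the text.

```python
def cocomo_index(ksloc):
    """Relative size index only: never a schedule or a cost."""
    return 2.94 * ksloc ** 1.10


def metrics_row(system, files):
    """Hypothetical helper. files: (path, code_lines, complexity) tuples (assumed shape)."""
    ksloc = sum(entry[1] for entry in files) / 1000
    if ksloc == 0:
        raise ValueError(f"{system}: no source lines counted")
    total_complexity = sum(entry[2] for entry in files)
    most_complex = max(files, key=lambda entry: entry[2])
    return {
        "system": system,
        "ksloc": round(ksloc, 1),
        "files": len(files),
        "complexity_per_ksloc": round(total_complexity / ksloc, 1),
        "most_complex_file": most_complex[0],
        "index": round(cocomo_index(ksloc), 1),
    }
```

Because the exponent is above 1, doubling KSLOC multiplies the index by about 2.14,
so the index preserves the KSLOC ranking while widening the gaps at the top.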

Write `analysis/portfolio.html` (dark `#1e1e1e` background, `#d4d4d4` text,
`#cc785c` accent, system-ui, CSS inline) with one row per system and the columns
**System · Lang · KSLOC · Files · Complexity per KSLOC · Most complex file · Dep
Freshness · Doc Coverage % · Complexity index · Risk**. Complexity index holds the
COCOMO index; grade its cells and the Risk cells green to red. Add a 2–3 sentence
recommendation of which system goes first and why. Tell the user to open the file,
then stop.
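
A possible way to grade a numeric column green to red. Linear interpolation of the
HSL hue between the column's minimum and maximum, the saturation and lightness
values, and both function names are assumptions for illustration.

```python
import html


def grade_color(value, low, high):
    """Hypothetical helper: hue 120 (green) at low, hue 0 (red) at high."""
    span = high - low
    position = 0.0 if span == 0 else (value - low) / span
    position = min(max(position, 0.0), 1.0)  # clamp out-of-range values
    hue = round(120 * (1 - position))
    # Assumption: a dark shade keeps #d4d4d4 text readable.
    return f"hsl({hue}, 55%, 30%)"


def graded_cell(value, column):
    """Hypothetical helper: one table cell graded against its whole column."""
    color = grade_color(value, min(column), max(column))
    return f'<td style="background:{color}">{html.escape(str(value))}</td>'
```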

---

# Single-system mode

Assess `legacy/$system` so a VP of Engineering could take a fact-grounded brief into a
budget meeting.

## Step 1 — Inventory

Run `scc legacy/$system` and `scc --by-file -s complexity legacy/$system | head -25` (the most
complex files). Use scc's COCOMO figure **only as a relative scale index** and
ignore its "Estimated Schedule Effort" and dollar lines: they project a
human-team timeline and budget, which are invalid for agentic modernization.

Without `scc`, use `cloc legacy/$system`, then compute the index yourself
(`2.94 × KSLOC^1.10`). Without `cloc` either, count lines by extension with
`find` + `wc -l` and rank complexity by decision keywords (`IF`/`EVALUATE`/`PERFORM`
for COBOL, `if`/`for`/`while`/`case`/`catch` for C-family languages). Say which tool
you used.
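
A rough sketch of the keyword fallback. The extension lists and `rank_files` are
assumptions, and the count is a plain regex match, so keywords inside comments and
strings are counted too.

```python
import re
from pathlib import Path

# Hyphens are part of COBOL words, so END-IF must not count as IF.
COBOL = re.compile(r"(?<![\w-])(?:IF|EVALUATE|PERFORM)(?![\w-])", re.IGNORECASE)
C_FAMILY = re.compile(r"\b(?:if|for|while|case|catch)\b")

# Assumption: these extensions cover the system; extend as needed.
PATTERNS = {ext: COBOL for ext in (".cbl", ".cob", ".cpy")}
PATTERNS.update({ext: C_FAMILY for ext in (".c", ".h", ".cpp", ".cs", ".java")})


def rank_files(root, top=25):
    """Hypothetical helper: (decisions, lines, path) rows, most decisions first."""
    rows = []
    for path in Path(root).rglob("*"):
        pattern = PATTERNS.get(path.suffix.lower())
        if pattern is None or not path.is_file():
            continue
        text = path.read_text(encoding="utf-8", errors="replace")
        # Counting newlines matches what wc -l reports.
        rows.append((len(pattern.findall(text)), text.count("\n"), str(path)))
    return sorted(rows, reverse=True)[:top]
```

When using `find` directly on a symlinked system directory, pass `-H` or add a
trailing slash; otherwise `find` does not descend into the link.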

## Step 2 — Technology fingerprint

Identify the following, citing file evidence for each: languages, frameworks and
runtime versions; build system and manifest locations; data stores (schemas,
copybooks, DDL, ORM configs); integration points (queues, APIs, batch interfaces,
screen maps); whether tests exist, and a rough signal of their coverage.
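
A first pass at collecting that evidence might match well-known file names and
extensions. The two lookup tables are an incomplete, assumed selection and
`fingerprint` is a hypothetical name; a match is a lead to open and confirm, not a
finding.

```python
from collections import defaultdict
from pathlib import Path

# Assumption: an illustrative subset of manifests and extensions.
BY_NAME = {
    "pom.xml": "build: Maven",
    "build.gradle": "build: Gradle",
    "package.json": "build: Node.js manifest",
    "go.mod": "build: Go modules",
    "Makefile": "build: make",
}
BY_SUFFIX = {
    ".sql": "data: SQL or DDL",
    ".cpy": "data: copybook",
    ".jcl": "integration: batch job",
    ".bms": "integration: screen map",
}


def fingerprint(root):
    """Hypothetical helper: map each label to the repo-relative files behind it."""
    root = Path(root)
    evidence = defaultdict(list)
    for path in sorted(root.rglob("*")):
        label = BY_NAME.get(path.name) or BY_SUFFIX.get(path.suffix.lower())
        if label and path.is_file():
            evidence[label].append(path.relative_to(root).as_posix())
    return dict(evidence)
```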

## Step 3 — Deep analysis (three subagents, in parallel)

1. **legacy-analyst** — "Build a structural map of legacy/$system: the 5–12 major
   functional domains (group optional subsystems under one umbrella), which
   files belong to each, and how they depend on each other (control flow and
   shared data). Return a markdown table and a Mermaid `graph TD` of the
   domains, clustered with `subgraph`, at most ~40 edges. Cite repo-relative
   paths. Flag dangling references."
2. **legacy-analyst** — "Identify technical debt in legacy/$system: dead code,
   deprecated APIs, duplication, god objects, missing error handling, hardcoded
   config. Return the top 10 by remediation value, each with file:line. Mask any
   credential value per your secret-handling rules."
3. **security-auditor** — "Scan legacy/$system for vulnerabilities: injection, auth
   weaknesses, hardcoded secrets, vulnerable dependencies, missing input
   validation. Return a CWE-tagged table with file:line and severity. Mask every
   credential (file:line plus a 2–4 character preview, never the value)."

Wait for all three and synthesize.
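
The masking the security-auditor is asked for (file:line plus a 2–4 character
preview) could look like this sketch. The `****` after the preview comes from the
security-auditor's secret-handling rules. The function names
and the rule of showing at most a quarter of the value are assumptions, not the
agents' own secret-handling rules.

```python
def mask_credential(value):
    """Hypothetical helper: a 2 to 4 character preview, never the value."""
    shown = min(4, len(value) // 4)  # assumption: reveal at most a quarter
    if shown < 2:
        return "****"  # assumption: too short to preview safely
    # A fixed-width mask does not reveal the exact length.
    return value[:shown] + "****"


def credential_reference(path, line, value):
    """Hypothetical helper: the form a credential takes in a findings table."""
    return f"{path}:{line} ({mask_credential(value)})"
```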

## Step 4 — Production runtime overlay (optional)

If telemetry exists (an APM MCP server, batch logs, runtime exports the user can
supply), gather p50/p95/p99 durations for the key jobs or routes, tag each domain
with its wall-clock cost and its variance (the p99/p50 ratio), and call out the
highest-variance domain as the operational risk. Include a small Runtime Profile
table. If no telemetry exists, say so in the assessment and move on.
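
A minimal sketch of the Runtime Profile rows, assuming raw positive durations are
already grouped by domain. The nearest-rank percentile method, summing durations as
the wall-clock cost, and the names are assumptions; an APM tool may interpolate
percentiles differently.

```python
import math


def percentile(samples, p):
    """Nearest-rank percentile (assumed method) of a non-empty list."""
    ordered = sorted(samples)
    rank = max(1, math.ceil(p * len(ordered) / 100))
    return ordered[rank - 1]


def runtime_profile(durations):
    """Hypothetical helper. durations: {domain: [seconds, ...]}, all positive."""
    rows = []
    for domain, samples in durations.items():
        p50, p95, p99 = (percentile(samples, p) for p in (50, 95, 99))
        rows.append({
            "domain": domain,
            "wall_clock": sum(samples),  # assumption: total observed time
            "p50": p50,
            "p95": p95,
            "p99": p99,
            "p99_over_p50": p99 / p50,
        })
    # Highest p99/p50 first: that domain is the operational risk.
    return sorted(rows, key=lambda row: row["p99_over_p50"], reverse=True)
```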

## Step 5 — Documentation gaps

Compare what the code *does* with what the README, docs and comments *say*. List the
top 5 behaviors or subsystems they omit or misdescribe that a new engineer would need
explained.

## Step 6 — Write the assessment

**Secrets first.** The assessment gets shared and committed, so discovered
credential values never appear in it. If credentials were found:

1. Ensure `analysis/.gitignore` contains `SECRETS.local.md` and `*.local.patch`
   (create or append). In a git repo, verify with
   `git check-ignore -q analysis/$system/SECRETS.local.md` before writing any
   finding. With no git repo (check for `.svn`, `.hg`, `CVS` too: a `.gitignore`
   protects nothing under another VCS), refuse `--show-secrets` and write
   `SECRETS.local.md` to `~/.modernize/$system/`, telling the user where and why.
2. Write `SECRETS.local.md` with, per credential, a masked preview, `file:line`, its
   type, what it grants, a guess at whether it is production or test, and rotation
   advice. Add a raw-value column only with `--show-secrets`, and in this file alone.
3. Masking applies to every section of `ASSESSMENT.md`, whichever agent produced
   the finding (Technical Debt quotes hardcoded config too). Security Findings
   points to "Credential inventory in SECRETS.local.md (gitignored; not for sharing)".
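
The first of these steps can be sketched as follows. The helper names are
hypothetical, and two choices are assumptions: another VCS marker at the top level
forces the home-directory fallback, and any `git check-ignore` failure other than
"not ignored" is read as "no git repo".

```python
import subprocess
from pathlib import Path

IGNORED = ("SECRETS.local.md", "*.local.patch")


def ensure_gitignore(analysis):
    """Hypothetical helper: create analysis/.gitignore or add the missing entries."""
    analysis.mkdir(parents=True, exist_ok=True)
    gitignore = analysis / ".gitignore"
    lines = gitignore.read_text().splitlines() if gitignore.exists() else []
    missing = [entry for entry in IGNORED if entry not in lines]
    if missing:
        gitignore.write_text("\n".join(lines + missing) + "\n")


def secrets_location(workspace, system):
    """Hypothetical helper: return (path, whether --show-secrets is allowed)."""
    workspace = Path(workspace)
    ensure_gitignore(workspace / "analysis")
    fallback = Path.home() / ".modernize" / system / "SECRETS.local.md"
    # Assumption: only the workspace root is checked for other VCS markers.
    if any((workspace / marker).exists() for marker in (".svn", ".hg", "CVS")):
        return fallback, False
    target = Path("analysis") / system / "SECRETS.local.md"
    try:
        status = subprocess.run(
            ["git", "check-ignore", "-q", str(target)],
            cwd=workspace,
            capture_output=True,
        ).returncode
    except FileNotFoundError:  # git is not installed
        return fallback, False
    if status == 0:  # ignored: safe to write inside the repo
        return workspace / target, True
    if status == 1:  # in a repo but not ignored: write nothing yet
        raise RuntimeError(f"{target} is not gitignored")
    return fallback, False  # assumption: a fatal error means no git repo
```

`git check-ignore` exits 0 when the path is ignored, 1 when it is not, and 128 on a
fatal error, so only exit 0 clears the in-repo write.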

Write `analysis/$system/ASSESSMENT.md` with:

- **Executive Summary** (3–4 sentences: what it is, how big, how risky, the headline
  recommendation)
- **System Inventory**
- **Architecture at a Glance** (domain table, refer to the diagram)
- **Production Runtime Profile** (or "no telemetry available")
- **Technical Debt** (top 10)
- **Security Findings** (CWE table)
- **Documentation Gaps** (top 5)
- **Relative Scale** (the index and KSLOC for ranking against other systems; state
  plainly that it is not a timeline or a cost, and print no person-months, schedule,
  cost or date)
- **Recommended Modernization Pattern**: one of Rehost, Replatform, Refactor,
  Rearchitect, Rebuild, Replace, with a one-paragraph rationale and the command it
  routes to:
  - a move to a newer version of the same technology (or its supporting platform) →
    `uplift`
  - a rewrite in another technology, piece by piece → `transform`
  - a rebuild on a new architecture → `reimagine`

Rehost (move as is) and Replace (buy or adopt a product) change no code, so no build
command applies: say so, and say what the analysis is still good for. For Rehost,
`map`, `harden` and the `preflight` build check show what the move must carry along;
for Replace, `extract-rules` turns what the system does into the acceptance criteria
a replacement is judged against.
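
The routing can be summarized as a small lookup. The short `change` labels and
`route` are hypothetical, and the sketch assumes the command follows from the kind
of change rather than from the pattern name.

```python
# Assumption: short labels standing in for the three kinds of change.
BUILD_COMMAND = {
    "newer version": "uplift",
    "piecewise rewrite": "transform",
    "new architecture": "reimagine",
}
# Patterns that change no code, and the commands that still help.
NO_BUILD = {
    "Rehost": ["map", "harden", "preflight"],
    "Replace": ["extract-rules"],
}
CODE_CHANGING = {"Replatform", "Refactor", "Rearchitect", "Rebuild"}


def route(pattern, change=None):
    """Hypothetical helper: return (build command or None, still-useful commands)."""
    if pattern in NO_BUILD:
        return None, NO_BUILD[pattern]
    if pattern not in CODE_CHANGING or change not in BUILD_COMMAND:
        raise ValueError(f"cannot route {pattern!r} with change {change!r}")
    return BUILD_COMMAND[change], []
```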

Also write `analysis/$system/ARCHITECTURE.mmd`, the Mermaid domain diagram from the
structural-map legacy-analyst in Step 3.

## Step 7 — Finish

Refresh the report: `python3 "${CLAUDE_PLUGIN_ROOT}/scripts/build_report.py" $system`
(a convenience: if it fails or `python3` is missing, say so in one line and carry on).

Tell the user the assessment is ready (`analysis/$system/ASSESSMENT.md`, and the
report at `analysis/$system/REPORT.html`) and that the next step is
`/code-modernization:modernize-map $system`.
