---
description: Write the phased Modernization Brief — the plan a steering committee approves and the build commands execute against
argument-hint: <system> [target-stack]
arguments: system target_stack
---

Synthesize everything in `analysis/$system/` into a **Modernization Brief**: the single
document a steering committee approves and engineering executes. Target stack:
`$target_stack` (if blank, use the one in `analysis/$system/INTENT.md`; if that names none, recommend one from the assessment).

First read `ASSESSMENT.md` and `topology.json` (with the `.mmd` files beside it) in `analysis/$system/`.
Never read `TOPOLOGY.html`: it is a viewer with the data minified inside. Read `BUSINESS_RULES.md`
too, unless this is a same-technology **uplift** (the intent or the assessment says so): an uplift
keeps the code, so its Behavior Contract is the recorded baseline and `extract-rules` can wait. If a
required file is missing, say so and stop: these files come from `assess`, `map` and `extract-rules`,
which run first. Four more inputs are conditional:

- **`RULE_REVIEWS.json` / `RULE_REVIEWS.md`**, if they exist (written by `/code-modernization:modernize-review`):
  a person's verdicts on individual rules. Never put a rule marked `wrong` or `discuss` in the Behavior
  Contract as settled behavior: list each one in §7 as an open question with the reviewer's note, and
  block the phase covering its module until the question is resolved. A `confirmed` rule counts as
  confirmed by a person.
- **`INTENT.md`**, if it exists (written by `/code-modernization:modernize`): what the person wants (goal, target,
  what must stay true). It is the objective of this plan; never override it with a guess. Its goal decides each
  phase's build command: a newer version of the same technology means `uplift`, a rewrite in another technology
  means `transform`, a rebuild on a new architecture means `reimagine`. Without it, the assessment's pattern decides.
- **`PREFLIGHT.md`**, if it exists. It holds two things nothing else has: the human's answers
  to preflight Check 0 (scope, local build and test, bespoke build infrastructure, prior
  attempts, what is off limits) and the Check 6 **scope boundary** (whether the source is a
  slice of a larger codebase, and what outside it depends on code inside it). Both constrain
  this plan more than anything derivable from the source. Never override a human's answer with
  a guess.
- **`DELTA_CATALOG.md`**, **required** when the target is a newer version of the *same* stack.
  An uplift's phase order is decided by its version deltas, above all by whether the existing
  tests can even run on the target runtime; phasing without the catalog is planning blind. If it
  is missing, produce it first (`/code-modernization:modernize-uplift $system <source> $target_stack`
  through its delta-catalog step, or the **version-delta-analyst** agent) and **wait for its result**:
  never end your turn while an agent is still running, and never write the brief before the catalog
  exists. Do not guess at deltas.
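
The input rules above can be sketched as two small decisions: which build command applies, and which
missing files stop the run versus get produced first. This is a minimal sketch; the function names and
the goal labels are hypothetical, and it assumes the assessment's pattern is already one of the three
command names.

```python
from typing import Optional

# Hypothetical goal labels: INTENT.md may word the goal differently.
COMMAND_FOR_GOAL = {
    "newer-version": "uplift",
    "rewrite": "transform",
    "rebuild": "reimagine",
}


def build_command(intent_goal: Optional[str], assessment_pattern: str) -> str:
    """The person's stated goal wins; the assessment's pattern is only the fallback."""
    if intent_goal is not None:
        return COMMAND_FOR_GOAL[intent_goal]
    return assessment_pattern


def check_inputs(present: set[str], command: str) -> dict[str, list[str]]:
    """Split missing files into those that stop the run and those to produce first."""
    required = ["ASSESSMENT.md", "topology.json"]
    produce = []
    if command == "uplift":
        # An uplift can go without the rules file but not without the delta catalog.
        if "DELTA_CATALOG.md" not in present:
            produce.append("DELTA_CATALOG.md")
    else:
        required.append("BUSINESS_RULES.md")
    return {"stop": [name for name in required if name not in present], "produce": produce}
```

The two lists stay separate because they lead to different actions: a `stop` entry ends the run with a
message, while a `produce` entry is generated and waited for.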

**Staleness.** If any input is newer than an existing `MODERNIZATION_BRIEF.md`, regenerating it is
justified. If the brief is newer than every input and the user re-ran this command anyway, ask what
changed. Record the input timestamps in the brief's header.
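
One way to apply the staleness rule, assuming file modification times are a fair proxy for "newer". The
helper names and the header line format are hypothetical.

```python
from datetime import datetime, timezone
from pathlib import Path

BRIEF = "MODERNIZATION_BRIEF.md"


def modified_times(analysis_dir: Path, names: list[str]) -> dict[str, float]:
    """Modification time of each named file that exists."""
    paths = {name: analysis_dir / name for name in names}
    return {name: path.stat().st_mtime for name, path in paths.items() if path.is_file()}


def staleness_action(mtimes: dict[str, float]) -> str:
    """Return 'write', 'regenerate' or 'ask' (hypothetical labels)."""
    if BRIEF not in mtimes:
        return "write"
    inputs = (time for name, time in mtimes.items() if name != BRIEF)
    # Assumption: a tie with the brief counts as "not newer", so the user is asked.
    return "regenerate" if any(time > mtimes[BRIEF] for time in inputs) else "ask"


def header_lines(mtimes: dict[str, float]) -> list[str]:
    """One UTC timestamp line per input, for the brief's header (assumed format)."""
    return [
        f"- {name}: {datetime.fromtimestamp(time, timezone.utc).isoformat(timespec='seconds')}"
        for name, time in sorted(mtimes.items())
        if name != BRIEF
    ]
```

A fresh `git clone` stamps files with the checkout time, so modification times can mislead there; the
timestamps recorded in the header give a second point of comparison.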

## The Brief

Write `analysis/$system/MODERNIZATION_BRIEF.md` with these sections.

**1. Objective.** One paragraph: from what, to what, why now.

**2. Target Architecture.** A Mermaid C4 Container diagram of the end state naming every service,
data store and integration, then a table mapping each legacy component to its target component(s).
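
The diagram and the table have to agree with each other. A minimal sketch of rendering the diagram and
checking that agreement, assuming services map to Mermaid's `Container`, data stores to `ContainerDb`
and integrations to `System_Ext`. The component names and data shapes are hypothetical.

```python
# Assumed mapping from component kind to Mermaid C4 element.
ELEMENT = {"service": "Container", "store": "ContainerDb", "integration": "System_Ext"}


def c4_diagram(nodes: dict[str, tuple[str, str]], links: list[tuple[str, str, str]]) -> str:
    """Render alias -> (kind, label) nodes and (source, target, label) links as Mermaid text."""
    lines = ["C4Container"]
    lines += [f'    {ELEMENT[kind]}({alias}, "{label}")' for alias, (kind, label) in nodes.items()]
    lines += [f'    Rel({source}, {target}, "{label}")' for source, target, label in links]
    return "\n".join(lines)


def mapping_gaps(
    legacy: list[str], mapping: dict[str, list[str]], nodes: dict[str, tuple[str, str]]
) -> tuple[list[str], list[str]]:
    """Return legacy components with no target, and targets absent from the diagram."""
    unmapped = sorted(name for name in legacy if not mapping.get(name))
    targets = {target for row in mapping.values() for target in row}
    return unmapped, sorted(targets - set(nodes))


# Hypothetical end state.
nodes = {"orders": ("service", "Orders API"), "db": ("store", "Orders DB")}
print(c4_diagram(nodes, [("orders", "db", "reads and writes")]))
```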

**3. Phased Sequence.** 3–6 phases, ordered by **strangler fig** for a cross-stack rewrite
(lowest risk and fewest dependencies first) or **build-graph leaf-first** for an uplift
(libraries before the apps that use them). For an uplift, three overrides decide whether the
plan works. The uplift command re-applies them at execution, so the brief must never disagree with it:

1. **The test harness is a prerequisite, not a leaf.** If the catalog shows the test framework or
   runner does not support the target (NUnit 2 or MSTest v1 on modern .NET, JUnit 4 without the
   vintage engine, `nose` on Python 3), migrating it is **Phase 1 by itself**.
2. **A dependency delta every consumer shares forces a coordinated cut** (an ORM major version,
   `javax` to `jakarta`): it gets its own cross-cutting phase, not an incremental leaf-first one.
3. **A shared node with consumers outside the scope** (from the preflight boundary check) needs an
   explicit decision in the phase that touches it: keep it buildable for old and new consumers
   (multi-targeting, publishing both), widen the scope to include the consumers, or schedule the
   break. Never silently migrate it in place.
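
The leaf-first order and its three overrides can be sketched with a layered topological sort. The
function, its parameters and the module names are hypothetical, and placing coordinated cuts directly
after the harness phase is an assumption: the delta catalog may call for another position.

```python
from graphlib import TopologicalSorter


def uplift_phases(
    depends_on: dict[str, set[str]],
    harness_blocked: bool,
    shared_cuts: list[str],
    consumed_outside: set[str],
    decisions: dict[str, str],
) -> list[list[str]]:
    """Order an uplift leaf-first; depends_on maps each module to the modules it uses."""
    # Override 3: a node with consumers outside the scope needs a recorded decision.
    undecided = sorted(consumed_outside - set(decisions))
    if undecided:
        raise ValueError(f"no scope decision for: {', '.join(undecided)}")

    phases = []
    # Override 1: an unsupported test harness is Phase 1 by itself.
    if harness_blocked:
        phases.append(["test-harness"])
    # Override 2: one cross-cutting phase per shared delta (position is an assumption).
    phases.extend([cut] for cut in shared_cuts)

    # Each round releases the modules whose dependencies are all done.
    sorter = TopologicalSorter(depends_on)
    sorter.prepare()  # raises CycleError if the build graph has a cycle
    while sorter.is_active():
        ready = sorted(sorter.get_ready())
        phases.append(ready)
        sorter.done(*ready)
    return phases


# Hypothetical build graph: two libraries on a shared core, one app on top.
graph = {"web": {"orders", "billing"}, "orders": {"core"}, "billing": {"core"}}
plan = uplift_phases(graph, True, ["javax-to-jakarta"], {"core"}, {"core": "multi-target"})
# [['test-harness'], ['javax-to-jakarta'], ['core'], ['billing', 'orders'], ['web']]
```

A deep graph yields more layers than the brief allows, so adjacent layers would be merged until 3–6
phases remain.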

Write every phase in this exact shape, because the build commands and the progress pane read it:

```
#### Phase N — <name>
Command: /code-modernization:modernize-transform | -uplift | -reimagine      (exactly one)
Modules: <module ids exactly as in topology.json, comma separated>
Scale: S | M | L | XL
Risk: <level>; <top 2 risks and mitigations>
Entry criteria:
- [ ] <a condition that can be checked>
Exit criteria:
- [ ] <a condition that can be checked>
```
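
Because other tools read this shape, it helps to check each phase against it before finishing. This is
a hypothetical lint, not the parser the build commands or the progress pane use; it assumes the
`Command:` line holds only the command name and that the first checkbox directly follows each criteria label.

```python
import re

# \u2014 is the dash between the phase number and its name.
HEADING = re.compile(r"^#### Phase \d+ \u2014 \S", re.MULTILINE)
COMMAND = re.compile(r"/code-modernization:modernize-(transform|uplift|reimagine)")


def field(block: str, name: str) -> str:
    """Text after 'name:' on its line, or '' when the line is absent."""
    match = re.search(rf"^{name}: *(.*)$", block, re.MULTILINE)
    return match.group(1).strip() if match else ""


def phase_problems(block: str, known_modules: set[str]) -> list[str]:
    """List every way one phase block departs from the required shape."""
    problems = []
    if not HEADING.search(block):
        problems.append("heading")
    # Assumption: no arguments follow the command name.
    if not COMMAND.fullmatch(field(block, "Command")):
        problems.append("command")
    modules = [m.strip() for m in field(block, "Modules").split(",") if m.strip()]
    if not modules:
        problems.append("modules")
    problems += [f"unknown module {m}" for m in modules if m not in known_modules]
    if field(block, "Scale") not in {"S", "M", "L", "XL"}:
        problems.append("scale")
    if not field(block, "Risk"):
        problems.append("risk")
    for label in ("Entry criteria", "Exit criteria"):
        # At least one checkbox, ticked or not, on the line after the label.
        if not re.search(rf"^{label}:\n- \[[ xX]\] \S", block, re.MULTILINE):
            problems.append(label.lower())
    return problems
```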

- `transform` is a cross-stack module rewrite, `reimagine` a greenfield rebuild, and `uplift` a
  same-stack version bump. When the target is a newer version of the same stack, use `uplift`, not
  `transform`.
- **Scale** is a T-shirt size anchored to the phase's share of the assessment's complexity index. It
  ranks phases against each other and is **not** a duration: state no person-months, weeks, dates or
  delivery estimates (agentic work does not track human-team productivity rates).
- **Criteria are conditions, never states.** "All P0 rules in Phase 1 proven equivalent" is a
  criterion; "P0 rules proven" is a claim. Make entry criteria *checkable preconditions* ("baseline
  recorded in `analysis/$system/BASELINE.md`", "pilot playbook approved"). The build commands read the
  brief and treat its criteria as binding. They may tick a box or add a note but never reword a criterion:
  a proposed change goes on a `Proposed revision:` line for the approver. Tell the approver they steer
  execution by editing this file: an edited criterion is honored, a chat message is not.
- Draw the phases as a Mermaid `flowchart LR` of **sequence and dependencies**, never a `gantt`
  (that encodes durations this plan deliberately does not claim).
- **Phase 1 is a pilot, and this brief is a hypothesis.** When a phase's units share one recipe (an
  uplift over many projects, a transform over many similar modules), name one representative unit as
  its first slice in the entry criteria. Say in §3 that what the pilot surfaces (a delta the analysis
  missed, a prerequisite that reorders the phases, an environment fact nobody wrote down) is *expected*
  to revise the brief, and that regenerating it after the pilot is the normal path. Legacy systems hide
  their surprises in the build and the runtime, not the source.
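
Three of the rules above are mechanical enough to sketch: sizing by share, the "tick but never reword"
limit, and the dependency flowchart. The share cutoffs are illustrative assumptions (this brief fixes
none), the helper names are hypothetical, and notes are assumed to sit on their own line.

```python
import re

# Illustrative cutoffs on a phase's share of the complexity index (assumed values).
CUTOFFS = [(0.10, "S"), (0.25, "M"), (0.45, "L")]
CRITERION = re.compile(r"^- \[[ xX]\] (.+)$", re.MULTILINE)


def scale(phase_index: float, total_index: float) -> str:
    """Relative size only: the result says nothing about duration."""
    share = phase_index / total_index
    for limit, size in CUTOFFS:
        if share < limit:
            return size
    return "XL"


def criteria_unchanged(before: str, after: str) -> bool:
    """True when checkbox texts match in order, whatever their tick state."""
    # Assumption: notes and 'Proposed revision:' lines are not checkbox lines.
    return CRITERION.findall(before) == CRITERION.findall(after)


def flowchart(names: dict[int, str], needs: dict[int, list[int]]) -> str:
    """Mermaid text with one node per phase and one arrow per dependency."""
    lines = ["flowchart LR"]
    lines += [f'    P{n}["Phase {n}: {name}"]' for n, name in sorted(names.items())]
    lines += [f"    P{dep} --> P{n}" for n in sorted(needs) for dep in needs[n]]
    return "\n".join(lines)
```

The `criteria_unchanged` check would apply to edits made by a build command only; the approver is free
to reword.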

**4. Business Walkthroughs.** For each persona flow in `topology.json` (`flows`), a short table:
persona, what happens in business language, which legacy modules implement it, and which phase
replaces each module. This is the section non-technical approvers read. If `topology.json` has no
flows, derive 2–3 from the entry points and mark them as needing SME confirmation.
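
A sketch of building one such table by joining a flow to the phases' `Modules:` lists. The keys
`persona`, `steps`, `label` and `nodes` follow the shape of a `flows` entry in the `topology.json`
schema.

```python
def walkthrough_table(flow: dict, phase_of: dict[str, int]) -> str:
    """Markdown table for one persona flow; phase_of maps module id to phase number."""
    rows = ["| Persona | What happens | Legacy modules | Replaced in |", "|---|---|---|---|"]
    for step in flow["steps"]:
        modules = ", ".join(step["nodes"])
        # A module no phase lists is shown as a gap instead of being dropped.
        phases = ", ".join(
            f"{m}: Phase {phase_of[m]}" if m in phase_of else f"{m}: unassigned"
            for m in step["nodes"]
        )
        rows.append(f"| {flow['persona']} | {step['label']} | {modules} | {phases} |")
    return "\n".join(rows)


# Hypothetical flow and phase assignment.
flow = {"persona": "Clerk", "steps": [{"label": "Posts an invoice", "nodes": ["ar", "gl"]}]}
print(walkthrough_table(flow, {"ar": 2}))
```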

**5. Behavior Contract.** The **P0 rules** from `BUSINESS_RULES.md` (those the system's core purpose
depends on, or that are costly if wrong). They MUST be proven equivalent before any phase ships, and
they become the regression suite. Flag any P0 rule below High confidence as a blocker needing SME
confirmation before its phase starts. For an uplift with no rules file, the contract is the baseline:
`analysis/$system/BASELINE.md` and the result files it points to, which the new version must reproduce.
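
Priority, confidence and review verdicts together decide where each rule lands. A minimal sketch: the
`Rule` fields, the rule ids and the flat verdict map are hypothetical shapes, and it assumes a
`confirmed` verdict satisfies the SME confirmation a lower-confidence rule needs.

```python
from dataclasses import dataclass


@dataclass(frozen=True)
class Rule:  # hypothetical shape of one BUSINESS_RULES.md entry
    id: str
    priority: str
    confidence: str


def sort_rules(rules: list[Rule], verdicts: dict[str, str]) -> dict[str, list[str]]:
    """Group rule ids into settled contract rules, blockers and open questions."""
    groups = {"settled": [], "blocker": [], "open": []}
    for rule in rules:
        verdict = verdicts.get(rule.id)
        if verdict in ("wrong", "discuss"):
            # Checked first: a disputed rule is an open question at any priority.
            groups["open"].append(rule.id)
        elif rule.priority != "P0":
            continue  # only P0 rules enter the contract
        elif verdict == "confirmed" or rule.confidence == "High":
            # Assumption: a person's confirmation clears the confidence blocker.
            groups["settled"].append(rule.id)
        else:
            groups["blocker"].append(rule.id)
    return groups
```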

**6. Validation Strategy.** For each phase, which combination of these applies: characterization
tests, contract tests, dual-execution diff, property-based tests, manual UAT.
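
To make one of these concrete, a dual-execution diff runs the legacy and new implementations on the
same inputs and reports every divergence. This sketch assumes both sides are callable in one process;
the two rounding functions are hypothetical stand-ins for a business rule.

```python
from decimal import ROUND_HALF_EVEN, ROUND_HALF_UP, Decimal
from typing import Any, Callable


def outcome(run: Callable[[Any], Any], case: Any) -> tuple[str, Any]:
    """Capture the result or the exception type, so failures are compared too."""
    try:
        return ("ok", run(case))
    except Exception as error:
        return ("error", type(error).__name__)


def dual_run_diff(legacy: Callable, modern: Callable, cases: list) -> list[tuple]:
    """Return (case, legacy outcome, modern outcome) for each case that differs."""
    results = [(case, outcome(legacy, case), outcome(modern, case)) for case in cases]
    return [row for row in results if row[1] != row[2]]


# Hypothetical rule: the two versions round a half cent differently.
def legacy_round(amount: str) -> Decimal:
    return Decimal(amount).quantize(Decimal("0.01"), rounding=ROUND_HALF_UP)


def modern_round(amount: str) -> Decimal:
    return Decimal(amount).quantize(Decimal("0.01"), rounding=ROUND_HALF_EVEN)


# Only "2.345" diverges: 2.35 under half-up, 2.34 under half-even.
diffs = dual_run_diff(legacy_round, modern_round, ["1.00", "2.345", "2.355"])
```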

**7. Open Questions.** Everything needing a human decision before Phase 1, plus every rule reviewed
as `wrong` or `discuss`, each as a checkbox the approver ticks.

**8. Approval Block**

```
Approved by: ________________  Date: __________
Approval covers: Phase 1 only | Full plan
```
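
A hypothetical reading of this block that treats anything incomplete as unapproved. It assumes the
approver fills both blanks and deletes the scope option that does not apply; it supplements the user's
explicit approval and does not replace it.

```python
import re
from typing import Optional


def approved_scope(brief: str) -> Optional[str]:
    """Return the approved scope, or None while the block is blank or ambiguous."""
    signed = re.search(r"^Approved by: *(.*?) +Date: *(.*)$", brief, re.MULTILINE)
    scope = re.search(r"^Approval covers: *(.*)$", brief, re.MULTILINE)
    if not signed or not scope:
        return None
    # A field holding only underscores and spaces is still blank.
    if not all(value.strip("_ ") for value in signed.groups()):
        return None
    # Assumption: exactly one option is left on the line.
    choice = scope.group(1).strip()
    return choice if choice in ("Phase 1 only", "Full plan") else None
```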

## Finish

Refresh the report: `python3 "${CLAUDE_PLUGIN_ROOT}/scripts/build_report.py" $system` (a convenience:
if it fails or `python3` is missing, say so in one line and carry on).

Present a summary of the brief and **stop: write nothing further until the user explicitly approves**
(use plan mode if the session supports it). This is the human control point, and "no objection" is
not approval. After approval, the next step is Phase 1's command.
