---
description: Run this first — checks the environment, records where the code lives, and says what to fix before anything else runs
argument-hint: <system> [target-stack] [--source <path>]
arguments: system target_stack
---

Check whether this environment can analyze — and eventually modernize — the
system `$system`, and tell the user exactly what to fix before the other
commands run into it. Without this check, a modernization fails late and
confusingly: metrics silently degrade without analysis tools, tests can't run
without a build toolchain, and dependency maps come out wrong when half the
source isn't in the tree.

Run every check even when an early one fails — the point is one complete
readiness report, not the first error.

## Where the code lives

The code is at `legacy/$system`: either a copy, or a symlink to where it really lives (the symlink lets a large
repository stay where it is). Nothing is ever copied for you.

- If `$ARGUMENTS` contains `--source <path>` (a directory, absolute or relative), check that the path exists and is
  neither the filesystem root nor the user's home directory. Then, only if `legacy/$system` does not exist yet,
  create the link: `mkdir -p legacy && ln -s <absolute path> legacy/$system` (on Windows, a junction:
  `cmd /c mklink /J legacy\$system <absolute path>`). If `legacy/$system` already exists and points elsewhere, say
  so and change nothing.
- Say where `legacy/$system` points (`readlink legacy/$system`, or "a directory in this workspace") in one line
  before you start.
- If `$target_stack` starts with `--`, it is a flag, not a stack: treat the target stack as not given.

Never modify anything under `legacy/$system`.
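
The `--source` rules can be sketched as a small function. This is a minimal sketch for POSIX systems (Windows needs the junction instead); the helper name `link_source` and its status strings are hypothetical.

```python
from pathlib import Path


def link_source(workspace: Path, system: str, source: str) -> str:
    """Hypothetical helper: apply the --source rules and return a one-line status."""
    target = Path(source).expanduser().resolve()
    if not target.is_dir():
        return f"refused: {target} is not a directory"
    # The filesystem root is the only path that is its own parent.
    if target == target.parent or target == Path.home().resolve():
        return f"refused: {target} is the filesystem root or the home directory"

    link = workspace / "legacy" / system
    # is_symlink() also catches a dangling link, which exists() reports as absent.
    if link.exists() or link.is_symlink():
        if link.resolve() == target:
            return f"already points at {target}"
        return f"unchanged: {link} points at {link.resolve()}"

    link.parent.mkdir(parents=True, exist_ok=True)
    link.symlink_to(target, target_is_directory=True)
    return f"linked {link} -> {target}"
```

The existence test comes before any write, so an existing link or copy is reported and never replaced.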

## Check 0 — Ask the human (these answers are not in the source)

The most expensive modernization mistakes are things a person who knows the
system answers in seconds. Ask **only** the five questions below — add none —
and accept "don't know" for any of them.

**Ask with the AskUserQuestion tool (a pop-up), never in chat text.** It takes
at most four questions per call: ask 1–4 in one call and 5 in a second. Give
each question its own options, one of them "Don't know", and let the person
type an answer instead. Do not print the questions in your reply and do not
answer them yourself. While the pop-up is open, run the other checks — none of
them needs the answers.

1. **Scope** — Is this code the complete system, or one slice of a larger
   codebase? If a slice: what *outside* it depends on code *inside* it, and is
   breaking those consumers acceptable? (Check 6 verifies the crossing from the
   source; the answer says whether it *matters*.)
2. **Build & test locally** — Can this environment restore, build, and run the
   tests? Roughly how long does the full CI pipeline take?
3. **Bespoke build infrastructure** — Is there organization-specific build or
   dependency machinery (an internal package feed, a code generator, a wrapper
   around the standard build tool) a newcomer would not guess? Where is it
   documented?
4. **Prior attempts** — Has anyone tried to modernize this before? What went wrong?
5. **Off limits** — Is anything in this code not allowed to change in this
   pass (a component another team owns, a frozen branch, generated code)?

Write each question in a section of `PREFLIGHT.md` called **Answers**, with the
person's answer **verbatim** under it — never paraphrase away a caveat. If a
question has no answer (the tool is unavailable, as in a headless run, or the
person skips it), write **an open item the human must fill in** under it. All
five always appear.
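
One way to render the section, as a sketch: the heading levels and the name `render_answers` are the sketch's own.

```python
from typing import List, Optional, Tuple

# Wording for a question that got no answer.
OPEN_ITEM = "**an open item the human must fill in**"


def render_answers(pairs: List[Tuple[str, Optional[str]]]) -> str:
    """Hypothetical helper: pairs holds (question text, answer or None)."""
    if len(pairs) != 5:
        raise ValueError("all five questions must appear")
    lines = ["## Answers", ""]
    for number, (question, answer) in enumerate(pairs, start=1):
        lines += [f"### {number}. {question}", ""]
        # The answer is copied unchanged; only None or blank text becomes an open item.
        lines += [answer if answer and answer.strip() else OPEN_ITEM, ""]
    return "\n".join(lines)
```

"Don't know" is an answer, so it is kept verbatim and does not become an open item.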

## Check 1 — Detect the stack

Fingerprint `legacy/$system` from file extensions and manifests: languages, build
system, deployment and config descriptors. Report what you found and the rough
file split.
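
A minimal sketch of the fingerprint, assuming extension counts are a good enough file split. The manifest list is an illustrative assumption to extend per stack, and `fingerprint` is a hypothetical name.

```python
import os
from collections import Counter
from pathlib import Path
from typing import List, Tuple

# Assumed, incomplete list of manifests and descriptors.
MANIFESTS = {"pom.xml", "build.gradle", "package.json", "pyproject.toml", "Makefile", "web.xml"}


def fingerprint(root: Path) -> Tuple[Counter, List[str]]:
    """Hypothetical helper: count files per extension and list known manifests."""
    root = root.resolve()  # follow the legacy/ symlink to the real tree
    extensions: Counter = Counter()
    manifests = []
    for dirpath, dirnames, filenames in os.walk(root):
        dirnames[:] = [d for d in dirnames if d != ".git"]  # skip git internals
        for name in filenames:
            path = Path(dirpath, name)
            extensions[path.suffix.lower() or "(none)"] += 1
            if name in MANIFESTS:
                manifests.append(path.relative_to(root).as_posix())
    return extensions, sorted(manifests)
```

`extensions.most_common(10)` gives the rough split to report.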

## Check 2 — Analysis tooling

For each tool, check availability (`command -v`) and version, and report what degrades without it:

| Tool | Used by | Without it |
|---|---|---|
| `scc` (or `cloc`) | assess | LOC and complexity fall back to `find` + `wc`; the COCOMO index gets coarser |
| `python3` (3.8 or newer; on Windows it may be `python` or `py -3`: use whichever runs Python 3 wherever a command says `python3`) | map, extract-rules, verify, report | the dependency scripts, the shard builder, the proof scripts and the HTML report can't run |
| `lizard` | assess --portfolio | complexity is estimated from decision-keyword counts |

Give the platform's install one-liner for anything missing.
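
Once a Python 3 has been found, the remaining probes can be sketched as follows. It assumes each tool accepts `--version`; `probe` is a hypothetical name, and `shutil.which` stands in for `command -v`.

```python
import shutil
import subprocess
from typing import List, Optional, Tuple


def probe(alternatives: List[str]) -> Optional[Tuple[str, str]]:
    """Hypothetical helper: return (tool, first version line) for the first tool found."""
    for tool in alternatives:
        if shutil.which(tool) is None:
            continue
        # Assumption: the tool supports --version; some print it on stderr.
        result = subprocess.run([tool, "--version"], capture_output=True, text=True)
        output = (result.stdout or result.stderr).strip().splitlines()
        return tool, output[0] if output else "version unknown"
    return None
```

`probe(["scc", "cloc"])` covers the first table row; `None` means the fallback in the last column applies.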

## Check 3 — Build toolchain (prove it on THIS code, not just presence)

**3a — Read the build definition first.** Something already builds this system.
Find the CI or pipeline definition (`azure-pipelines.yml`, `Jenkinsfile`,
`.github/workflows/`, `.gitlab-ci.yml`, build JCL procs, a `Makefile`) and the
build configuration above or beside the source (`Directory.Build.props` and
`nuget.config`; a parent POM, `settings.xml` or `.mvn/`; a private-registry
`.npmrc` or `pip.conf`; a root `build/`, `eng/` or `scripts/`). Together these
are the most honest record of the pinned toolchain, where dependencies really
come from and which steps a naive build skips. Quote the pinned version and the
dependency source, and flag anything bespoke: a transformation must not discover
a homegrown binary-resolution scheme halfway through.
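
A sketch of the upward search, assuming a `.git` entry marks the repository root. It matches fixed names only, so build JCL procs still need a separate look; `find_build_definitions` is a hypothetical name.

```python
from pathlib import Path
from typing import List

NAMES = [
    "azure-pipelines.yml", "Jenkinsfile", ".github/workflows", ".gitlab-ci.yml",
    "Makefile", "Directory.Build.props", "nuget.config", "pom.xml", "settings.xml",
    ".mvn", ".npmrc", "pip.conf", "build", "eng", "scripts",
]


def find_build_definitions(source: Path) -> List[Path]:
    """Hypothetical helper: collect build files in source and in each parent directory."""
    start = source.resolve()  # climb from the real location, not from the link
    found = []
    for directory in [start, *start.parents]:
        found += [directory / name for name in NAMES if (directory / name).exists()]
        if (directory / ".git").exists():  # assumption: nothing above the repo root applies
            break
    return found
```

With no `.git` above the source, the search climbs to the filesystem root, so discard hits that are clearly unrelated.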

**3b — Smoke test, escalating.** Find the compiler or interpreter for the
detected stack (GnuCOBOL `cobc`, a JDK with Maven or Gradle, `cc`/`make`,
`dotnet`, ...), then prove it works on this code:

- **Level 1, any stack:** syntax-compile one representative file
  (`cobc -fsyntax-only`, `javac`, `gcc -fsyntax-only`). Catches missing
  copybooks and includes, dialect flags, fixed versus free format.
- **Level 2, any stack with a build system:** restore and build ONE whole small
  project the way 3a says CI does. A one-file compile misses private feeds,
  code generation, shared props and pinned SDKs — where large codebases hide
  their surprises.

A failed smoke test is the most valuable output of this command: report the
actual error and diagnose it (missing copybook or include path, missing dialect
flag, a dependency the standard feed cannot resolve). Level 2 being *impossible*
(no build system, a mainframe stack with no local runtime) is a fact, not a
failure: equivalence then falls back to recorded traces.
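
A minimal sketch of Level 1 that keeps the actual compiler error and separates "failed" from "unavailable". The extension mapping, the `extra_flags` parameter and the name `syntax_check` are assumptions.

```python
import shutil
import subprocess
import tempfile
from pathlib import Path
from typing import Sequence, Tuple


def syntax_check(path: Path, extra_flags: Sequence[str] = ()) -> Tuple[str, str]:
    """Hypothetical helper: return ("ok" | "failed" | "unavailable", compiler stderr)."""
    with tempfile.TemporaryDirectory() as scratch:
        # Assumed mapping. javac gets -d so class files land in scratch, not in legacy/.
        commands = {
            ".cbl": ["cobc", "-fsyntax-only"],
            ".cob": ["cobc", "-fsyntax-only"],
            ".c": ["gcc", "-fsyntax-only"],
            ".java": ["javac", "-d", scratch],
        }
        command = commands.get(path.suffix.lower())
        if command is None or shutil.which(command[0]) is None:
            return "unavailable", ""
        result = subprocess.run(
            [*command, *extra_flags, str(path.resolve())],
            cwd=scratch, capture_output=True, text=True, errors="replace",
        )
        return ("ok" if result.returncode == 0 else "failed"), result.stderr
```

The compiler runs from the scratch directory, so pass the include paths and dialect flags found in 3a as absolute values in `extra_flags`; otherwise a resolvable copybook can look missing.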

If `$target_stack` was given, prove it with a throwaway project, not a version
string: in a scratch directory outside `legacy/$system` (`mktemp -d`), create the
smallest project the stack allows, restore, build, run one passing test with its
real package manager and test framework, then delete it. A target that cannot
build here is a finding.
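
The throwaway-project check can be sketched as a generic runner. The name `prove_target` and the Python example files are hypothetical; a real run would list the target stack's own restore, build and test commands as steps.

```python
import subprocess
import sys
import tempfile
from pathlib import Path
from typing import Dict, List, Tuple


def prove_target(files: Dict[str, str], steps: List[List[str]]) -> Tuple[bool, str]:
    """Hypothetical helper: write files to a scratch dir, run steps, stop at the first failure."""
    with tempfile.TemporaryDirectory() as scratch:  # deleted on exit, pass or fail
        for name, text in files.items():
            path = Path(scratch, name)
            path.parent.mkdir(parents=True, exist_ok=True)
            path.write_text(text)
        for step in steps:
            try:
                result = subprocess.run(step, cwd=scratch, capture_output=True, text=True)
            except FileNotFoundError:
                return False, f"{step[0]} is not installed"
            if result.returncode != 0:
                return False, result.stdout + result.stderr
    return True, ""


# Illustrative Python target: one passing test, no dependencies to restore.
FILES = {
    "test_smoke.py": (
        "import unittest\n\n"
        "class Smoke(unittest.TestCase):\n"
        "    def test_it(self):\n"
        "        self.assertEqual(1 + 1, 2)\n"
    )
}
STEPS = [[sys.executable, "-m", "unittest"]]
```

`prove_target(FILES, STEPS)` returns the failing step's output, which is the text to quote in the finding.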

## Check 4 — Source completeness

The map is only as good as what is in the tree. Look for the stack's equivalents of:

- **Referenced-but-missing includes** — copybooks, headers, imports that resolve
  nowhere. Count them and list the top names.
- **Deployment and config descriptors** — JCL, CICS CSD, `web.xml` or route
  configs, cron and scheduler definitions. Without them, entry points and the
  code-to-storage join are guesswork.
- **Data definitions** — DDL, schemas, record layouts, ORM mappings.
- **Binary-only artifacts** — load modules, jars, DLLs with no source. Flag them now.
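
For the first item, a rough sketch for COBOL. It assumes fixed-format source, copybooks with a `.cpy` extension and one-line `COPY` statements; `missing_copybooks` is a hypothetical name, and a regex scan is an approximation of what a preprocessor would resolve.

```python
import re
from collections import Counter
from pathlib import Path

# COPY as a whole word (not the tail of a name such as WS-COPY), then the member name.
COPY = re.compile(r"""(?<![\w-])COPY\s+["']?([\w-]+)""", re.IGNORECASE)


def missing_copybooks(root: Path) -> Counter:
    """Hypothetical helper: count references to copybooks that are not in the tree."""
    files = [p for p in root.resolve().rglob("*") if p.is_file()]
    available = {p.stem.upper() for p in files if p.suffix.lower() == ".cpy"}
    missing: Counter = Counter()
    for path in files:
        if path.suffix.lower() not in {".cbl", ".cob", ".cpy"}:
            continue
        for line in path.read_text(errors="replace").splitlines():
            if line[6:7] == "*":  # fixed format: an asterisk in column 7 marks a comment
                continue
            for name in COPY.findall(line):
                if name.upper() not in available:
                    missing[name.upper()] += 1
    return missing
```

`len(missing)` is the count to report and `missing.most_common(10)` gives the top names.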

## Check 5 — Optional context

- **Production telemetry** — is an APM MCP server connected, or are batch logs
  and runtime exports available? (Enables the runtime overlay in assess.)
- **Version control** — is `legacy/$system` under git with real history? (Change
  frequency sharpens risk ranking.)

## Check 6 — Scope boundary (is `$system` the whole world, or a slice?)

Every downstream command assumes `legacy/$system` *is* the system. When it is one
directory inside a larger repository (a monorepo module, one solution folder, a
subsystem sharing includes with siblings), that assumption is the most dangerous
one in the run, and nothing else checks it. Resolve any symlink, then look for a
repository, solution or reactor root above `legacy/$system`, and for manifests or
includes inside it that reach outside. If you find either, report both directions:

- **Outbound** — things inside that depend on source outside (project or module
  references, shared includes, a parent build file). The map and the delta
  catalog only see what is under `legacy/$system`, so each one is a dependency they will
  silently miss. List them.
- **Inbound** — things outside that depend on things inside: the **blast
  radius**. An in-place migration of a node with outside consumers breaks each of
  them. Grep the sibling manifests for references into `legacy/$system`, list the nodes
  they use, and say plainly that each needs an explicit decision *before* any
  in-place change: keep it buildable for old and new consumers during the
  transition, widen the scope to include the consumers, or schedule the break.
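
Both directions can come from one pass over the manifests. This sketch assumes a .NET repository with literal `ProjectReference` paths in `.csproj` files (MSBuild properties are not expanded); `crossings` is a hypothetical name, and other stacks need their own pattern.

```python
import re
from pathlib import Path
from typing import List, Tuple

# Assumption: Include is the first attribute and is double-quoted.
REFERENCE = re.compile(r'<ProjectReference\s+Include="([^"]+)"')
Edge = Tuple[Path, Path]


def crossings(repo_root: Path, system_dir: Path) -> Tuple[List[Edge], List[Edge]]:
    """Hypothetical helper: return (outbound, inbound) references across the boundary."""
    system_dir = system_dir.resolve()
    outbound, inbound = [], []
    for found in sorted(repo_root.resolve().rglob("*.csproj")):
        project = found.resolve()
        for raw in REFERENCE.findall(project.read_text(errors="replace")):
            # Project files often use backslashes; normalize before resolving.
            target = (project.parent / raw.replace("\\", "/")).resolve()
            source_inside = system_dir in project.parents
            target_inside = system_dir in target.parents
            if source_inside and not target_inside:
                outbound.append((project, target))
            elif target_inside and not source_inside:
                inbound.append((project, target))
    return outbound, inbound
```

The distinct targets in `inbound` are the shared nodes that each need a decision.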

If `$system` is a standalone repository, one line saying so is the whole check.

## Check 7 — Is the source protected from edits?

Every command is written never to edit `legacy/$system`, but that is only a convention until something enforces it.
This check is **read-only**: never edit a settings file and never suggest loosening a permission. Read whichever
exist: the project's `.claude/settings.json` and `.claude/settings.local.json`, and the user settings
(`~/.claude/settings.json`, or `settings.json` in `CLAUDE_CONFIG_DIR`).

In each `permissions.deny` list, look for an `Edit` rule covering everything under `legacy/`: `Edit(legacy/**)`,
`Edit(./legacy/**)`, `Edit(**/legacy/**)`, `Edit(/legacy/**)` (project files only; in user settings a leading `/`
anchors at `~/.claude`), an absolute `Edit(//…/legacy/**)`, or a broader `Edit` deny. **If `legacy/$system` is a
symlink, a deny rule must also cover the link's real target** (`Edit(//real/path/**)`): the `legacy/` rule matches the
link's path, not its target's. A `Write(...)` rule does not count: file writes are matched through `Edit`. Report only
which file holds the rule and the rule itself; user settings can hold credentials, so quote nothing else.
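
A read-only sketch of the lookup for one settings file, assuming POSIX paths. It compares rules by exact string, so a broader glob (other than a bare `Edit`) still needs a manual look; `matching_rules` and its parameters are hypothetical.

```python
import json
from pathlib import Path
from typing import List, Tuple


def matching_rules(
    settings: Path, is_project: bool, workspace: Path, system: str
) -> Tuple[List[str], List[str]]:
    """Hypothetical helper: return (rules covering legacy/, rules covering the real target)."""
    if not settings.is_file():
        return [], []
    # Only permissions.deny is kept, so nothing else in the file can be quoted.
    deny = json.loads(settings.read_text()).get("permissions", {}).get("deny", [])

    legacy = workspace.resolve() / "legacy"
    # An absolute rule is one extra slash in front of the absolute path.
    legacy_ok = {"Edit", "Edit(legacy/**)", "Edit(./legacy/**)", "Edit(**/legacy/**)",
                 f"Edit(/{legacy.as_posix()}/**)"}
    if is_project:
        legacy_ok.add("Edit(/legacy/**)")  # counts in project files only

    target = (legacy / system).resolve()
    target_ok = {"Edit", f"Edit(/{target.as_posix()}/**)"}
    return [r for r in deny if r in legacy_ok], [r for r in deny if r in target_ok]
```

The second list matters only when `legacy/$system` is a symlink, and the two matches may come from different files.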

The status is ✅ or ⚠️, never ❌, and changes no command's verdict:

- **✅** — matching deny rules exist (for the link and its target, when it is a link). Name the file and rules. If one
  is a bare `Edit`, say it also blocks `analysis/` and `modernized/`, where commands write.
- **⚠️** — none found, or the target of a symlink is not covered. Print this snippet for the project's
  `.claude/settings.json` (merged into `permissions.deny` if that list exists), adding
  `Edit(//<real path of the target>/**)` when `legacy/$system` is a symlink:

  ```json
  { "permissions": { "deny": ["Edit(/legacy/**)"] } }
  ```

  Managed (organization) settings are not read here, so a rule set there would not show up.

Say this on either status, so a green row is not read as a guarantee: a permission rule covers Claude's file tools and
the shell commands it recognizes (`sed`, `tee`, `> file`), not a script that opens the files itself. The hard guarantee
comes from the operating system: a read-only mount, or a sandbox that blocks shell writes.

## Report

Write `analysis/$system/PREFLIGHT.md`. **Lead with the Answers section and the
Check 6 finding** — downstream commands (`brief` above all) read those two.
Then a table, one row per check, status ✅ / ⚠️ / ❌, what was found and the fix
for anything not green, then a **Ready / Ready-with-gaps / Not ready** verdict per
command:

- `assess`, `map`, `extract-rules` — Checks 1–2 mostly green and few missing includes.
- `brief` — needs only the discovery artifacts (plus `DELTA_CATALOG.md` for a
  same-stack uplift); no tooling.
- `transform`, `reimagine` — also need Check 3 green for the **target** stack. A
  red legacy toolchain is Ready-with-gaps rather than Not ready: equivalence falls back
  to recorded traces instead of dual execution (normal for code with no local
  runtime).
- `harden` — Check 2 plus any stack-specific SAST tooling found.
- `uplift` — Check 3 green for the **target** version, plus, when `$target_stack`
  looks like a version bump:
  - (a) Is the **source** runtime also here? Both present means a true dual run;
    target-only means equivalence degrades to recorded outputs (say which).
  - (b) Is the ecosystem's **migration tool** installed (`upgrade-assistant`,
    OpenRewrite, `pyupgrade`, `ng`)? Missing is Ready-with-gaps: the delta
    catalog is then Claude-derived only.
  - (c) Did Check 6 find **inbound consumers**? That is Ready-with-gaps (no plan
    exists yet to record a decision in), but it is the gap that matters most:
    name the shared nodes and say `brief` must give each an explicit transition
    decision, and `uplift` will not migrate a shared node in place without one.
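
The `uplift` verdict can be sketched as a small decision function over the target toolchain, the migration tool and inbound consumers. The name `uplift_verdict` and its parameters are hypothetical.

```python
from typing import List, Sequence, Tuple


def uplift_verdict(
    target_builds: bool,
    migration_tool: bool,
    shared_nodes: Sequence[str],
) -> Tuple[str, List[str]]:
    """Hypothetical helper: return (verdict, gaps to report, most important first)."""
    if not target_builds:  # uplift needs Check 3 green for the target version
        return "Not ready", ["target version does not build here"]
    gaps = []
    if shared_nodes:  # listed first: it is the gap that matters most
        gaps.append("brief must decide a transition for: " + ", ".join(shared_nodes))
    if not migration_tool:
        gaps.append("delta catalog is Claude-derived only")
    return ("Ready-with-gaps" if gaps else "Ready"), gaps
```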

Print the table in the session too. End with the single most important fix if
anything is red, and the next step: `/code-modernization:modernize-assess $system`.
