---
description: Confirm or correct the business rules that need a person's judgement; the plan and the build read your answers
argument-hint: <system> [flagged|p0|all]
arguments: system scope
---

Ask a person to decide the business rules in `analysis/$system/BUSINESS_RULES.md` that depend on judgement, and record each answer so the plan and the build honor it. Agents mined the rules and a second agent checked every citation, but only someone who knows the business can say whether a rule is *right*: whether a truncation is intended or a defect, whether a threshold is still the policy. This command asks in a pop-up and never edits `BUSINESS_RULES.md`.

## 1 — Choose the rules

Read `BUSINESS_RULES.md` (each card has a `### RULE-NNN` heading, a Priority, a Confidence, and sometimes a suspected defect or an SME question) and, if it exists, `analysis/$system/RULE_REVIEWS.json`. Skip the rules already decided there and say how many you skipped. `$scope` picks from the rest:

- **flagged** (the default): P0 rules that have a suspected defect, an SME question or less than High confidence, plus any rule the brief's open questions name.
- **p0**: every P0 rule.
- **all**: every rule.

Say how many rules you will ask about and roughly how long that takes (about a minute per ten rules). If none are left, say so and give the next command.
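
The selection can be sketched as below, to make the three scopes unambiguous. It is an illustration, not a script this plugin ships: `Rule`, its field names and `choose_rules` are hypothetical, and it assumes any rule with an entry in `reviews` counts as already decided.

```python
from typing import NamedTuple


class Rule(NamedTuple):
    """Hypothetical parsed form of one rule card; field names are assumptions."""
    id: str
    priority: str
    confidence: str
    suspected_defect: str = ""
    sme_question: str = ""


def choose_rules(rules, reviews, scope="", brief_named=()):
    """Hypothetical helper: return (rules to ask, number skipped as decided)."""
    scope = scope or "flagged"  # flagged is the default
    if scope not in ("flagged", "p0", "all"):
        raise ValueError(f"unknown scope: {scope}")

    # Assumption: any recorded verdict counts as "already decided".
    pending = [r for r in rules if r.id not in reviews]

    def wanted(rule):
        if scope == "all":
            return True
        if scope == "p0":
            return rule.priority == "P0"
        # flagged: a doubtful P0 rule, or any rule the brief's open questions name
        doubtful = bool(
            rule.suspected_defect or rule.sme_question or rule.confidence != "High"
        )
        return (rule.priority == "P0" and doubtful) or rule.id in brief_named

    return [r for r in pending if wanted(r)], len(rules) - len(pending)
```

Under `flagged`, a rule the brief names is asked whatever its priority.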

## 2 — Ask

Use the AskUserQuestion tool, never chat text, with up to four rules per call and one question per rule:

- **Header**: the rule's id.
- **Question**: the title, the plain-English statement, its Given/When/Then in one line, the cited lines (`file:line`), and the suspected defect or SME question if it has one.
- **Options**: **Right** (the rule is correct and wanted), **Wrong, or not wanted** (it misdescribes the code, or the code does this today but should not), **Not sure** (needs a discussion).

The person can type a note instead of choosing: what is right, or the question that needs answering. Keep the note in their words. Stop asking when they say to.

Record verdicts the person already typed in the request (`RULE-004 wrong: it truncates on purpose`) as given, with no pop-up for those rules. If you have neither the tool nor typed verdicts (a headless run), do not guess: leave every rule unreviewed and say so.
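
A minimal sketch of separating typed verdicts from the rules that still need a pop-up. Both helpers are hypothetical, and so is the grammar: it assumes one verdict per line, worded `right`, `wrong` or `not sure`, with an optional note after a colon.

```python
import re

# Typed wording -> stored verdict; the accepted wordings are an assumption.
VERDICTS = {"right": "confirmed", "wrong": "wrong", "not sure": "discuss"}
TYPED = re.compile(
    r"(RULE-\d+)\s+(right|wrong|not sure)\s*(?::\s*(.*))?", re.IGNORECASE
)


def typed_verdicts(request):
    """Hypothetical helper: map rule id -> (verdict, note) for typed answers."""
    found = {}
    for line in request.splitlines():  # assumption: one verdict per line
        match = TYPED.fullmatch(line.strip())
        if match:
            rule_id, word, note = match.groups()
            # The note is kept in the person's own words.
            found[rule_id.upper()] = (VERDICTS[word.lower()], note or "")
    return found


def question_batches(rule_ids, typed, size=4):
    """Hypothetical helper: group the unanswered rules, up to four per call."""
    left = [r for r in rule_ids if r not in typed]
    return [left[i:i + size] for i in range(0, len(left), size)]
```

A line that does not match yields no verdict, so its rule stays in the pop-up queue rather than being guessed.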

## 3 — Record

Merge the answers into `analysis/$system/RULE_REVIEWS.json`, the same file the live progress pane's review deck (`/modernize-review-pane`) writes:

```json
{ "system": "<name>", "version": 1, "reviews": {
    "RULE-004": { "verdict": "confirmed", "at": "<ISO time>", "title": "<the rule's title>", "note": "<their words, optional>" } } }
```

`verdict` is `confirmed` (Right), `wrong` (Wrong, or not wanted) or `discuss` (Not sure). Change an earlier entry only when a new answer replaces it.

Write `analysis/$system/RULE_REVIEWS.md` from the merged JSON: a short paragraph, then a table `Rule | Verdict | When | Title | Note`, sorted by rule number.

Refresh the report with `python3 "${CLAUDE_PLUGIN_ROOT}/scripts/build_report.py" $system`. The report is a convenience: if the script fails or `python3` is missing, say so in one line and carry on.
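
The merge and the table might look like this sketch, which shows untouched entries surviving and the sort running on the rule number. `merge_reviews`, `review_table` and the shape of `answers` are hypothetical; UTC timestamps and omitting an empty `note` are assumptions.

```python
import json
from datetime import datetime, timezone
from pathlib import Path

VALID = {"confirmed", "wrong", "discuss"}


def merge_reviews(folder, system, answers):
    """Hypothetical helper; answers maps rule id -> (verdict, title, note)."""
    path = Path(folder) / "RULE_REVIEWS.json"
    if path.exists():
        data = json.loads(path.read_text(encoding="utf-8"))
    else:
        data = {"system": system, "version": 1, "reviews": {}}

    # Assumption: timestamps are UTC, to the second.
    now = datetime.now(timezone.utc).isoformat(timespec="seconds")
    for rule_id, (verdict, title, note) in answers.items():
        if verdict not in VALID:
            raise ValueError(f"{rule_id}: unknown verdict {verdict}")
        entry = {"verdict": verdict, "at": now, "title": title}
        if note:  # assumption: an empty note is left out
            entry["note"] = note
        data["reviews"][rule_id] = entry  # only newly answered rules change

    text = json.dumps(data, indent=2, ensure_ascii=False) + "\n"
    path.write_text(text, encoding="utf-8")
    return data


def review_table(reviews):
    """Hypothetical helper: render the markdown table, sorted by rule number."""
    def cell(text):
        # Pipes and newlines in a note would break the table row.
        return text.replace("|", "\\|").replace("\n", " ")

    rows = ["| Rule | Verdict | When | Title | Note |", "|---|---|---|---|---|"]
    for rule_id in sorted(reviews, key=lambda r: int(r.split("-")[1])):
        e = reviews[rule_id]
        cells = [rule_id, e["verdict"], e["at"], e["title"], e.get("note", "")]
        rows.append("| " + " | ".join(cell(c) for c in cells) + " |")
    return "\n".join(rows)
```

The sketch re-reads the file just before writing because the review deck writes it too; it takes no lock, so a simultaneous write could still be lost.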

## 4 — What happens next

Tell the person, in three lines:

- Rules marked wrong or needing discussion are not settled.
- `brief` lists them as open questions and never builds a Behavior Contract on them.
- `transform` and `reimagine` will not pin a wrong rule as the oracle, and they stop on a P0 rule still under discussion.

Then give the next command: `/code-modernization:modernize-brief $system` (run it again if the brief exists and any rule changed), or the brief's next build command when the plan is already approved.
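
As a rough sketch of those consequences, not of how the later commands are implemented, the verdicts sort into three groups. `downstream_effects`, its `priorities` argument and the key names are hypothetical.

```python
def downstream_effects(reviews, priorities):
    """Hypothetical helper; priorities maps rule id -> "P0", "P1" and so on."""
    wrong = {r for r, e in reviews.items() if e["verdict"] == "wrong"}
    discuss = {r for r, e in reviews.items() if e["verdict"] == "discuss"}
    return {
        # brief: listed as open questions, kept out of the Behavior Contract
        "open_questions": sorted(wrong | discuss),
        # transform and reimagine: never pinned as the oracle
        "not_oracle": sorted(wrong),
        # transform and reimagine: stop here
        "blocks_build": sorted(r for r in discuss if priorities.get(r) == "P0"),
    }
```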
