---
description: Where am I? Progress, what is stale, and the exact next command to run — start here when unsure
argument-hint: <system>
arguments: system
---

Report where the modernization of `$system` stands, in one screen. This command only inspects, with one
exception: it refreshes `analysis/$system/REPORT.html` by running
`python3 "${CLAUDE_PLUGIN_ROOT}/scripts/build_report.py" $system`. The refresh is a convenience: if it fails or
`python3` is missing, say so in one line and carry on. If no artifacts exist yet, the answer is
`/code-modernization:modernize $system --source <path to the code>`, which asks what the person wants and starts
preflight.
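
A minimal sketch of the best-effort refresh, showing that a failure becomes a one-line note and never stops the
report. The helper `refresh_report`, its parameters and the note wording are hypothetical.

```python
import os
import subprocess


def refresh_report(system, plugin_root, interpreter="python3"):
    """Hypothetical helper: return a one-line note on failure, None on success."""
    script = os.path.join(plugin_root, "scripts", "build_report.py")
    try:
        result = subprocess.run([interpreter, script, system], capture_output=True, text=True)
    except FileNotFoundError:
        # Raised when the interpreter itself cannot be found.
        return f"REPORT.html not refreshed: {interpreter} is missing"
    if result.returncode != 0:
        return f"REPORT.html not refreshed: build_report.py exited with {result.returncode}"
    return None
```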

## 1 — Inventory

Check `analysis/$system/` and `modernized/$system*/` and build a table, one row per stage, with each artifact's
presence and modification time:

| Stage | Artifacts |
|---|---|
| intent | `INTENT.md` (what the person wants; written by `/code-modernization:modernize`) |
| preflight | `PREFLIGHT.md` (are the Check 0 human answers and the Check 6 scope-boundary finding there?), where `legacy/$system` points (does that directory exist?) |
| assess | `ASSESSMENT.md`, `ARCHITECTURE.mmd` |
| map | `topology.json`, `TOPOLOGY.html`, `*.mmd`, `extract_topology.*` |
| extract-rules | `BUSINESS_RULES.md`, `DATA_OBJECTS.md` |
| review | `RULE_REVIEWS.json`: how many flagged rules a person has decided (confirmed, wrong, needs discussion), and how many are still open |
| brief | `MODERNIZATION_BRIEF.md` (is the approval block signed?) |
| harden | `SECURITY_FINDINGS.md`, `security_remediation.patch` |
| uplift | `DELTA_CATALOG.md`, `BASELINE.md`, `PLAYBOOK.md` (no playbook means the pilot has not happened, so the fan-out must not start), `modernized/$system-uplifted/UPLIFT_NOTES.md` (per unit: does it build on the target? is the baseline reproduced?) |
| transform | each `modernized/$system/<module>/`: tests present? `TRANSFORMATION_NOTES.md` present (its completion marker)? |
| reimagine | `modernized/$system-reimagined/`: per-service acceptance tests, and the `CLAUDE.md` handoff (the completion marker for this stage, because `reimagine` does not write `TRANSFORMATION_NOTES.md`) |
| equivalence | `EQUIVALENCE.json`: how many cases were executed, how many are the same and how many differ (any differing or missing case, or zero cases executed, is a failure) |
| verify | `VERIFICATION.md` (written by `/code-modernization:modernize-verify`): the verdict per built module (PROVEN, PARTLY PROVEN or NOT PROVEN) and whether a person has signed it. A built module with no `VERIFICATION.md`, or one older than the module's code or tests, is **not proven yet** |
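
The mechanical parts of the table (presence, modification time, the equivalence rule and the "not proven yet"
rule) could look like the sketch below. It covers only four stages. All function names are hypothetical, and it
assumes that bare file names live in `analysis/<system>/`, that the equivalence counts were already read from
`EQUIVALENCE.json`, and that every non-Markdown file in a module is code or a test.

```python
from pathlib import Path

# Subset of the table. Assumption: these patterns are relative to analysis/<system>/.
STAGES = {
    "intent": ["INTENT.md"],
    "assess": ["ASSESSMENT.md", "ARCHITECTURE.mmd"],
    "map": ["topology.json", "TOPOLOGY.html", "*.mmd", "extract_topology.*"],
    "extract-rules": ["BUSINESS_RULES.md", "DATA_OBJECTS.md"],
}


def inventory(root, system):
    """Hypothetical helper: map stage -> pattern -> newest mtime (None if absent)."""
    base = Path(root) / "analysis" / system
    return {
        stage: {
            pattern: max((p.stat().st_mtime for p in base.glob(pattern)), default=None)
            for pattern in patterns
        }
        for stage, patterns in STAGES.items()
    }


def equivalence_passes(executed, differs, missing):
    """Hypothetical helper: zero executed cases is a failure, not a vacuous pass."""
    return executed > 0 and differs == 0 and missing == 0


def not_proven_yet(verification, module_dir):
    """Hypothetical helper: True if VERIFICATION.md is absent or older than the module."""
    verification = Path(verification)
    if not verification.exists():
        return True
    verified_at = verification.stat().st_mtime
    # Assumption: any non-Markdown file counts as code or tests.
    return any(
        p.stat().st_mtime > verified_at
        for p in Path(module_dir).rglob("*")
        if p.is_file() and p.suffix != ".md"
    )
```

A `False` from `not_proven_yet` only says the verdict is current; the verdict and the signature still have to be
read from the file.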

## 2 — Stale

Flag any artifact older than one it derives from:

- The brief is older than `ASSESSMENT.md`, `topology.json` or `BUSINESS_RULES.md`: it no longer reflects
  discovery, so rerun `brief`.
- An uplift's brief is older than `DELTA_CATALOG.md`, or there is no catalog: phase order was decided without the
  version deltas, so rerun `brief`.
- `TOPOLOGY.html` is older than `topology.json`: rerun the render step of `map`.
- A `TRANSFORMATION_NOTES.md` is older than `BUSINESS_RULES.md`: the module may not implement the latest rules, so
  list which modules are affected.
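
These staleness rules reduce to comparing modification times, as in this minimal sketch. The helpers `older` and
`stale_artifacts`, the `is_uplift` flag and the message wording are hypothetical, and it assumes the analysis
artifacts sit directly in `analysis/<system>/`.

```python
from pathlib import Path


def older(derived, source):
    """Hypothetical helper: True only if both files exist and derived predates source."""
    return derived.exists() and source.exists() and derived.stat().st_mtime < source.stat().st_mtime


def stale_artifacts(root, system, is_uplift=False):
    """Hypothetical helper: return one message per stale artifact."""
    # Assumption: analysis artifacts live directly in analysis/<system>/.
    analysis = Path(root) / "analysis" / system
    brief = analysis / "MODERNIZATION_BRIEF.md"
    catalog = analysis / "DELTA_CATALOG.md"
    flags = []
    for name in ("ASSESSMENT.md", "topology.json", "BUSINESS_RULES.md"):
        if older(brief, analysis / name):
            flags.append(f"brief older than {name}: rerun brief")
    # For an uplift, a missing catalog is flagged the same way as a newer one.
    if is_uplift and brief.exists() and (not catalog.exists() or older(brief, catalog)):
        flags.append("brief written without the version deltas: rerun brief")
    if older(analysis / "TOPOLOGY.html", analysis / "topology.json"):
        flags.append("TOPOLOGY.html older than topology.json: rerun the render step of map")
    # One notes file per transformed module; report each affected module by name.
    for notes in sorted((Path(root) / "modernized" / system).glob("*/TRANSFORMATION_NOTES.md")):
        if older(notes, analysis / "BUSINESS_RULES.md"):
            flags.append(f"{notes.parent.name} may not implement the latest rules")
    return flags
```

Git sets a file's modification time when it writes the file, so times in a fresh clone may not reflect the order
in which the artifacts were produced.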

## 3 — Secrets hygiene

Check that `analysis/.gitignore` exists and covers `SECRETS.local.md` and `*.local.patch` (use `git check-ignore`
in a git repo). If `SECRETS.local.md` exists, confirm it is NOT tracked (`git ls-files --error-unmatch <path>`
should exit non-zero) and was never committed (`git log --all --oneline -- <path>` should print nothing). If the
file is tracked or appears in history, say so prominently and recommend rotating the secrets and scrubbing the
history.
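
One way to run these checks, sketched under the assumption that `repo` is a git working tree and `secret` is the
repo-relative path of `SECRETS.local.md`. The helpers `git` and `secrets_findings` and the probe name
`probe.local.patch` are hypothetical.

```python
import subprocess
from pathlib import Path


def git(repo, *args):
    """Hypothetical helper: run git in repo without raising on a non-zero exit."""
    return subprocess.run(["git", "-C", str(repo), *args], capture_output=True, text=True)


def secrets_findings(repo, secret):
    """Hypothetical helper: return hygiene problems; an empty list means clean."""
    findings = []
    if not (Path(repo) / "analysis" / ".gitignore").exists():
        findings.append("analysis/.gitignore is missing")
    # Hypothetical file name, used only to exercise the *.local.patch pattern.
    probe = str(Path(secret).with_name("probe.local.patch"))
    for path in (secret, probe):
        # Exit 0 means ignored; --no-index tests the patterns even for tracked files.
        if git(repo, "check-ignore", "-q", "--no-index", "--", path).returncode != 0:
            findings.append(f"not ignored: {path}")
    if (Path(repo) / secret).exists():
        # Success is the bad outcome here: exit 0 means the file is tracked.
        if git(repo, "ls-files", "--error-unmatch", "--", secret).returncode == 0:
            findings.append(f"tracked: {secret}")
        # Any output means a commit on some ref touched the file.
        if git(repo, "log", "--all", "--oneline", "--", secret).stdout.strip():
            findings.append(f"in history: {secret}")
    return findings
```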

## 4 — Verdict

End with three lines:

- **Where you are:** the furthest completed stage and how much it covers ("mapped 100%, 2 of 14 modules transformed, 1 proven").
- **What is stale:** or "nothing".
- **Next command:** the single most useful next step as the exact command line to paste, with a one-line reason.
  The order is `preflight`, `assess`, `map`, `extract-rules`, `review` (when rules are flagged for a person),
  `brief` (needs approval), the brief's Phase 1 command (`transform`, `uplift` or `reimagine`), `verify` for what
  was built, and finally `harden`. Never call a built module done until `verify` says PROVEN and a person has
  signed it, and put `verify` ahead of building the next module.
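
The ordering above can be sketched as a first-match decision. The function `next_stage` and all its parameters
are hypothetical; it returns a stage name only, ignores stale artifacts, and assumes the inputs were gathered
during the inventory.

```python
DISCOVERY = ("preflight", "assess", "map", "extract-rules")


def next_stage(done, open_rules, brief_signed, phase1, unproven, unbuilt):
    """Hypothetical helper: return the next stage name, or None if nothing is left.

    done: completed stage names; open_rules: flagged rules nobody has decided;
    unproven: built modules not yet PROVEN and signed; unbuilt: modules left to build.
    """
    for stage in DISCOVERY:
        if stage not in done:
            return stage
    if open_rules:
        return "review"
    if not brief_signed:
        return "brief"
    # Checked before phase1 so verify comes ahead of building the next module.
    if unproven:
        return "verify"
    if unbuilt:
        return phase1  # "transform", "uplift" or "reimagine"
    return None if "harden" in done else "harden"


# Two modules built, one still unproven, twelve left to build.
print(next_stage(set(DISCOVERY), 0, True, "transform", unproven=1, unbuilt=12))  # prints verify
```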
