---
description: Rewrite one legacy module in the target stack, with tests that prove it behaves the same
argument-hint: <system> [module] [target-stack]
arguments: system module target_stack
---

Transform module **`$module`** of `$system` into **$target_stack**, with proof of behavioral
equivalence. This is one vertical slice of a strangler fig migration (the old system is replaced
one module at a time); output goes to `modernized/$system/$module/`.

The code is `legacy/$system`, often a symlink to where it really lives: say where it points
(`readlink legacy/$system`) in one line before you start. If `legacy/$system` does not exist, stop and
say so: nothing can run without the code, so the fix is
`/code-modernization:modernize $system --source <path to the code>`.

Run every subagent in the foreground and wait for its result: never end your turn while one is still
running. Before you finish, stop any server or other process you started (a legacy app on a local
port, a watcher), and say you did.

**If `$module` or `$target_stack` is empty**, read `analysis/$system/MODERNIZATION_BRIEF.md`. Take the
target stack it names. For the module, go through the phases whose `Command:` is `transform` in order
and take the first module that has no `modernized/$system/<module>/TRANSFORMATION_NOTES.md` yet. With
no brief, take the target from `INTENT.md`. Say which you picked.
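
A minimal sketch of that module selection, assuming the brief has already been parsed into an ordered
list of phases. The function `next_module` and the `command` and `modules` keys are hypothetical; only
the notes path comes from this command.

```python
from pathlib import Path


def next_module(phases, system, root="."):
    """Return the first module still to transform, or None when none is left."""
    # Assumption: each phase is a hypothetical dict such as
    # {"command": "transform", "modules": ["billing", "ledger"]}, in brief order.
    for phase in phases:
        if phase["command"] != "transform":
            continue
        for module in phase["modules"]:
            # The notes file marks a module as already transformed.
            notes = Path(root) / "modernized" / system / module / "TRANSFORMATION_NOTES.md"
            if not notes.exists():
                return module
    return None
```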

## Step 0 — Toolchain, then the plan (human gate)

**Target stack (required).** The runtime, package manager and test framework must respond
(`java -version` and `mvn -v`, `node -v` and `npm -v`, `python3 -V` and `pytest --version`). If any
does not, stop and say what to install: going on to the plan gate would only postpone the failure.
Point to `/code-modernization:modernize-preflight $system $target_stack`.
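
One way to run that check is sketched here. The probe commands are the ones listed above; the stack
keys and `missing_tools` are hypothetical, and "responds" is assumed to mean "is on the `PATH` and
exits with status 0".

```python
import shutil
import subprocess

# Probe commands per stack; the dictionary keys are hypothetical labels.
PROBES = {
    "java": [["java", "-version"], ["mvn", "-v"]],
    "node": [["node", "-v"], ["npm", "-v"]],
    "python": [["python3", "-V"], ["pytest", "--version"]],
}


def missing_tools(probes):
    """Return the name of every tool that is absent or fails its probe."""
    missing = []
    for name, *args in probes:
        path = shutil.which(name)
        # Assumption: a working tool exits with status 0 on its version flag.
        if path is None or subprocess.run([path, *args], capture_output=True).returncode != 0:
            missing.append(name)
    return missing
```

A non-empty result from, say, `missing_tools(PROBES["java"])` is the list of things to install.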

**Legacy stack (advisory, never a blocker).** Try a syntax-only compile of the module. Legacy code
often cannot be built locally at all (CICS and IMS programs have no local translator; the real runtime
is a mainframe you do not have). If it cannot, dual execution (running old and new on the same inputs)
is not possible, and the tests assert against **recorded traces and golden-master fixtures** instead
(real production outputs, captured reports, SME-confirmed examples). Say so in the plan and in
`TRANSFORMATION_NOTES.md` ("equivalence is trace-based; legacy was not executable here"), so reviewers
know how strong the proof is.
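
A minimal sketch of a trace-based check, assuming the recordings are stored as a JSON list of `input`
and `expected` pairs. That fixture layout and `check_against_golden` are hypothetical.

```python
import json
from pathlib import Path


def check_against_golden(fixture_path, implementation):
    """Compare new code with recorded legacy outputs; return the number of cases run."""
    path = Path(fixture_path)
    # A missing or empty fixture is a failure: with no oracle, nothing is proved.
    if not path.is_file():
        raise AssertionError(f"golden-master fixture missing: {path}")
    # Assumption: the file holds [{"input": ..., "expected": ...}, ...].
    cases = json.loads(path.read_text(encoding="utf-8"))
    if not cases:
        raise AssertionError(f"golden-master fixture is empty: {path}")
    for case in cases:
        actual = implementation(case["input"])
        if actual != case["expected"]:
            raise AssertionError(f"{case['input']!r}: got {actual!r}, expected {case['expected']!r}")
    return len(cases)
```

Such a check only covers the inputs that were recorded.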

**Run the old system only where it is safe.** Record baselines from the legacy code running on this
machine, or against a test environment the person named. Never call a production or third-party
service, register an account, or send or change real data to record a baseline unless the person
approved that exact target in the plan (say which calls, and which of them write). A token, password
or session cookie in a recorded response is a secret: replace it with a fixed fake value before
anything is saved, and never print it.
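
A minimal sketch of that scrubbing step, assuming the recorded response is parsed JSON and secrets sit
under recognizable key names. The key list, the `FAKE` value and `scrub` are hypothetical.

```python
# Assumption: these hypothetical key names cover the secrets in this system's responses.
SECRET_KEYS = {"token", "access_token", "password", "authorization", "cookie", "set-cookie"}
FAKE = "FAKE-SECRET"  # fixed, so repeated recordings stay byte-identical


def scrub(value):
    """Return a copy of parsed JSON with secret-named fields replaced by FAKE."""
    if isinstance(value, dict):
        return {
            key: FAKE if key.lower() in SECRET_KEYS else scrub(item)
            for key, item in value.items()
        }
    if isinstance(value, list):
        return [scrub(item) for item in value]
    return value
```

Call it on the in-memory response, before the first write to disk. Matching on key names misses a
secret embedded in free text or a URL, so those still need their own handling.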

**The brief is binding.** If `MODERNIZATION_BRIEF.md` exists, find the phase whose `Command:` is
`transform` and whose `Modules:` include `$module`, and treat its scope, entry criteria, exit criteria
and any edits the user made as binding. An unmet entry criterion is the next step: meet it, never
re-plan around it. If no phase covers `$module`, stop and ask which phase it belongs to.
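
The phase lookup can be sketched as follows. The brief writes every phase in one exact shape (each
phase under a `#### Phase N — <name>` heading, with a `Command:` line such as
`/code-modernization:modernize-transform` and a comma-separated `Modules:` line), and `find_phase` is a
hypothetical name.

```python
import re


def find_phase(brief_text, command, module):
    """Return the heading of the phase that covers `module`, or None (stop and ask)."""
    # Every phase starts with a "#### Phase N — <name>" heading.
    for section in re.split(r"(?m)^(?=#### Phase )", brief_text):
        # "Command:" and "Modules:" start their own lines.
        fields = dict(re.findall(r"(?m)^(Command|Modules):[ \t]*(.+)", section))
        modules = [name.strip() for name in fields.get("Modules", "").split(",")]
        if fields.get("Command", "").strip() == command and module in modules:
            return section.splitlines()[0].lstrip("# ")
    return None
```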

Read the module's source, the rules in `BUSINESS_RULES.md` that reference it, and any verdicts on
those rules in `analysis/$system/RULE_REVIEWS.json`. A rule marked `wrong` is not pinned as the oracle:
use the reviewer's note for what is right, and if the note does not say, ask. A P0 rule marked
`discuss` is a question to settle at this plan gate, before any code.

Then present the plan and **stop: write no code until the user explicitly approves** (use plan mode if
available). The plan states which source files are in scope, the target structure, which rules and
behaviors it implements, how you will prove equivalence, and anything ambiguous that needs a human
decision now.
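
A minimal sketch of how the review verdicts sort the rules before the plan gate. The `verdict` and
`note` keys are the ones each entry under `reviews` in `RULE_REVIEWS.json` holds, and `triage` is a
hypothetical name. A `discuss` rule below P0 lands in no list, since this command does not say how to treat one.

```python
def triage(priorities, reviews):
    """Split rule ids into: pin as written, pin from the reviewer's note, ask the user."""
    # priorities maps rule id to its priority, such as "P0"; reviews is the file's
    # "reviews" object, which maps rule id to an entry with "verdict" and an optional "note".
    pin, corrected, ask = [], {}, []
    for rule_id, priority in priorities.items():
        review = reviews.get(rule_id, {})
        verdict = review.get("verdict")
        if verdict == "wrong":
            if review.get("note"):
                corrected[rule_id] = review["note"]  # the note replaces the rule as oracle
            else:
                ask.append(rule_id)
        elif verdict == "discuss" and priority == "P0":
            ask.append(rule_id)
        elif verdict != "discuss":
            pin.append(rule_id)
    return pin, corrected, ask
```

A non-empty note may still not say what is right, so read each one and move it to the questions if it
does not.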

## Step 1 — Characterization tests first

Spawn the **test-engineer** subagent: "Write characterization tests for module $module of legacy/$system.
Read the source, identify every observable behavior and encode each as a test with concrete input and
expected output derived from the legacy logic. Target framework: <right for $target_stack>. Write to
`modernized/$system/$module/src/test/`. These tests define 'done'. Name the `RULE-NNN` id(s) each test pins
(from `analysis/$system/BUSINESS_RULES.md`) in its name or a one-line comment, so the trace can find it. Follow your secret-handling rules:
no credential from legacy code becomes a fixture; use fake same-shape values and read anything live
from environment variables." Show the user the test file and get a yes before going on.
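
A minimal sketch of what such tests can look like, assuming a Python target with pytest. The rules,
their ids, the numbers and `late_fee` are all hypothetical, and `late_fee` is included only so the
sketch runs: at this step the real implementation does not exist yet.

```python
from decimal import ROUND_HALF_UP, Decimal


def late_fee(balance, days_late):
    """Hypothetical stand-in: 1.5% of the balance once a payment is over 30 days late."""
    if days_late <= 30:
        return Decimal("0.00")
    return (balance * Decimal("0.015")).quantize(Decimal("0.01"), rounding=ROUND_HALF_UP)


def test_no_fee_on_day_30():
    # RULE-001 (hypothetical): the last day without a fee
    assert late_fee(Decimal("100.00"), 30) == Decimal("0.00")


def test_fee_starts_on_day_31():
    # RULE-001 (hypothetical): the first day with a fee
    assert late_fee(Decimal("100.00"), 31) == Decimal("1.50")


def test_half_cent_rounds_up():
    # RULE-002 (hypothetical): 3.00 * 0.015 = 0.045, which half-even rounding would make 0.04
    assert late_fee(Decimal("3.00"), 31) == Decimal("0.05")
```

The inputs sit on both sides of the threshold and on a rounding tie, so a small behavioral drift in
either place turns a test red.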

## Step 2 — Idiomatic transformation

Write the implementation in `modernized/$system/$module/src/main/`. **Write what a senior
$target_stack engineer would write from the *specification*, not from the legacy structure:** do not
mirror COBOL paragraphs as methods or keep names like `WS-TEMP-AMT-X`; use the target's idioms
(records, streams, injection, proper error types). Include the domain model, service logic, API
surface and configuration, and link each class to the rule IDs it implements in a short comment.
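
A minimal sketch of that style, assuming a Python target: a record type, an error type, injected
configuration and rule IDs in a short comment. Every class, rule and id in it is hypothetical.

```python
from decimal import Decimal
from typing import NamedTuple


class InvalidOrderError(ValueError):
    """Raised on bad input, in place of a legacy-style status flag."""


class OrderLine(NamedTuple):
    quantity: int
    unit_price: Decimal


# Implements RULE-010 (positive quantities) and RULE-011 (bulk discount); both hypothetical.
class OrderPricing:
    def __init__(self, bulk_threshold: Decimal, bulk_discount: Decimal):
        # Configuration is injected by the caller, not hard-coded in the logic.
        self._bulk_threshold = bulk_threshold
        self._bulk_discount = bulk_discount

    def total(self, lines):
        if any(line.quantity <= 0 for line in lines):
            raise InvalidOrderError("quantity must be positive")
        subtotal = sum((line.quantity * line.unit_price for line in lines), Decimal("0"))
        if subtotal >= self._bulk_threshold:
            return subtotal * (1 - self._bulk_discount)
        return subtotal
```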

## Step 3 — Prove it, and prove the proof can fail

While iterating, run only this module's tests; run the whole suite once before Step 4.

1. **Run the tests** (`cd modernized/$system/$module` and the stack's test command) and show the
   output. Fix and rerun until green.
2. **Count what ran.** Report `equivalence cases executed: N`. A run that executed **zero** cases proved
   nothing, and a comparison test must **fail, never skip,** when its legacy oracle or fixture is
   missing: a suite that is green because everything skipped is not green. If the oracle was
   unreachable, fix that; do not report the suite as passing.
3. **Show the tests can fail.** Temporarily break the new code in one small way that matters (change a
   rounding mode, shift a threshold by one, flip a comparison), confirm at least one test goes red,
   restore it, and record `Canary: <the change> → <N> tests failed` in the notes. If nothing failed,
   the tests do not pin the behavior: strengthen them before going on.
4. **When the legacy code can run here**, also run both systems on the same inputs, save each output
   under `analysis/$system/equivalence/legacy/` and `.../new/`, list the pairs in
   `analysis/$system/equivalence/cases.json` (paths relative to that folder; the schema is at the top of
   `scripts/compare.py`), and run
   `python3 "${CLAUDE_PLUGIN_ROOT}/scripts/compare.py" analysis/$system/equivalence/cases.json --out analysis/$system/EQUIVALENCE.json`.
   That script, not your judgment, decides same or different. Mask only fields that legitimately vary
   (timestamps, generated ids) and say what each mask hides. A difference you accept is recorded with a
   reason in the case's `approvedDifference`, and only a person accepts it.
   Do not mask floating-point numbers that another compiler or math library prints slightly
   differently: give that case a `tolerance` (`rel` or `abs`, and a `why`). Numbers written with a
   decimal point or exponent are then compared within that tolerance, every other byte is compared
   exactly, and the tolerance is listed in the result.
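
The executed count, the canary and the tolerance rule can be sketched together as follows. This
illustrates the behavior described in the steps above and is not the code of `compare.py`, which stays
the judge. The functions, the case keys other than `tolerance`, `rel` and `abs`, and the sample data
are hypothetical.

```python
import math
import re

# A number written with a decimal point or an exponent; plain integers do not match.
FLOAT = re.compile(r"([-+]?\d+(?:\.\d+(?:[eE][-+]?\d+)?|[eE][-+]?\d+))")


def same(legacy, new, tolerance=None):
    """Exact match, except that floats may differ within the tolerance when one is given."""
    if tolerance is None:
        return legacy == new
    old_parts, new_parts = FLOAT.split(legacy), FLOAT.split(new)
    if len(old_parts) != len(new_parts):
        return False
    for index, (old, cur) in enumerate(zip(old_parts, new_parts)):
        if index % 2 == 0:  # even slots hold the text between the numbers
            if old != cur:
                return False
        elif not math.isclose(float(old), float(cur),
                              rel_tol=tolerance.get("rel", 0.0),
                              abs_tol=tolerance.get("abs", 0.0)):
            return False
    return True


def run_suite(cases, implementation):
    """Return (executed, failed); zero cases is an error, never a pass."""
    if not cases:
        raise AssertionError("equivalence cases executed: 0")
    failed = sum(
        not same(case["legacy"], implementation(case["input"]), case.get("tolerance"))
        for case in cases
    )
    return len(cases), failed


def flag(amount, threshold=100):
    """Hypothetical new code under test."""
    return f"amount={amount:.2f} flagged={amount >= threshold}"


# Hypothetical recorded legacy outputs on both sides of the threshold.
CASES = [
    {"input": 99, "legacy": "amount=99.00 flagged=False"},
    {"input": 100, "legacy": "amount=100.00 flagged=True"},
]

executed, failed = run_suite(CASES, flag)
# Canary: shift the threshold by one; at least one case must now fail.
_, canary_failed = run_suite(CASES, lambda amount: flag(amount, threshold=101))
print(f"equivalence cases executed: {executed}")
```

The canary is caught only because one case sits exactly on the threshold; without it, the shifted
code would pass.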

## Step 4 — Notes and a side-by-side

Write `modernized/$system/$module/TRANSFORMATION_NOTES.md`: a mapping table (legacy file:lines to target
file:lines, per behavior); deliberate deviations with rationale; what was NOT migrated (dead code,
unreachable branches) and why; the canary result and the executed-case count; follow-ups for the next
dependent module. Show one representative behavior side by side
(`diff -y --width=160 <(sed -n '<lines>p' <legacy file>) <target file>`). Never pick a credential-bearing
range, and mask any credential-like literal in the notes: they live in `modernized/` and get committed.
The notes are your own evidence; `/code-modernization:modernize-verify $system $module` is the
independent re-check (it re-runs the tests and the comparison, tries new inputs, and gives one verdict).
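
A minimal sketch of a guard for choosing the side-by-side range, assuming credential-bearing lines
mention a recognizable keyword. The keyword list and `safe_range` are hypothetical, and a heuristic like
this does not replace reading the range.

```python
import re

# Assumption: these hypothetical keywords flag the lines that may hold a credential.
SUSPECT = re.compile(r"password|passwd|secret|token|api[_-]?key", re.IGNORECASE)


def safe_range(source, first, last):
    """Return lines first..last (1-indexed, inclusive), or refuse if any looks sensitive."""
    selected = source.splitlines()[first - 1:last]
    hits = [number for number, line in enumerate(selected, start=first) if SUSPECT.search(line)]
    if hits:
        # Report line numbers only, so the error never echoes the secret.
        raise ValueError(f"credential-like content on lines {hits}; pick another range")
    return selected
```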

## Step 5 — Architecture review

Spawn the **architecture-critic** subagent to review the code against $target_stack best practice.
Apply HIGH-severity feedback and list the rest in the notes.

Report: tests passing, cases executed, lines of legacy retired, where the artifacts are. Refresh the
report with `python3 "${CLAUDE_PLUGIN_ROOT}/scripts/build_report.py" $system`. This is a convenience:
if it fails or `python3` is missing, say so in one line and carry on. The next step is the brief's next
module, or `/code-modernization:modernize-harden $system` when the phase is done.
