---
description: Prove the modernized code behaves like the legacy, with an independent re-check and one verdict per module
argument-hint: <system> [module]
arguments: system module
---

Re-check, independently, that the modernized code of `$system` behaves like the legacy, and give each module one
verdict: **PROVEN**, **PARTLY PROVEN** or **NOT PROVEN**. Run it after `transform`, `uplift` or `reimagine`, in a
fresh session if you can: what the build left behind is a claim, and this command re-runs it. **A script computes
the verdict, not you** (fixed rules, written into the output), and it counts tests only from files it parses
itself: **keep the result file or the raw log of every test run and every canary run, and never type a count into
`test-runs.json`.** Write nothing in `legacy/`; never hand-edit the built code, the tests, an output or a result
to improve a verdict; and never tick or approve anything a person owns. Run every command from the workspace root.

The legacy code is `legacy/$system`, often a symlink to where it really lives: say where it points (`readlink legacy/$system`)
in one line before you start. Run any subagent in the foreground and wait for its result: never end your turn while one is
still running. Before you finish, stop any server or other process you started, and say you did. Before running any suite or
the legacy code, read its configuration for the databases and services it connects to: if any is not a local or throwaway
instance, stop and ask which environment to use.
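
A minimal sketch of that connection check, assuming the connection strings are URL-shaped (optionally behind a `jdbc:`
prefix). `is_local` is a hypothetical helper, not part of the plugin, and it answers "ask" for anything it cannot place.

```python
import ipaddress
from urllib.parse import urlsplit


def is_local(url: str) -> bool:
    """Hypothetical helper: True only when the URL clearly names this machine."""
    # Assumption: a JDBC string wraps an ordinary URL behind "jdbc:".
    if url.startswith("jdbc:"):
        url = url[len("jdbc:"):]
    host = urlsplit(url).hostname
    if host is None:
        return False  # no host found: treat as unknown and ask
    if host == "localhost":
        return True
    try:
        return ipaddress.ip_address(host).is_loopback
    except ValueError:
        return False  # a DNS name other than localhost: ask
```

A loopback address can still be a tunnel to a shared database, so `True` is a hint rather than a guarantee.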

## 1 — What was built

**Rewrite:** each folder in `modernized/$system/`. **Same-stack uplift:** the working copy `modernized/$system-uplifted/`
(the pack calls it `$system-uplifted`; its units are named in the Code and Command lines of `BASELINE.md`).
**Reimagine:** each service in `modernized/$system-reimagined/`. Name each one you find. With a `$module` (for an uplift, a
unit), re-run only that one; the pack still judges every built module from its current evidence, never from an earlier run.
A folder that holds only test code and the files that build it (a parity harness, say) is test tooling: the pack lists it as
not judged and leaves it out of the verdict.
If nothing is built, say so and stop: the next step is the brief's Phase 1 command (`/code-modernization:modernize-status $system`).
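
The three layouts can be listed with a short sketch. `built_targets` is a hypothetical helper; it assumes hidden folders are
not modules, and it does not try to spot test tooling, which the pack classifies itself.

```python
from pathlib import Path


def _subdirs(folder: Path) -> list[str]:
    """Names of the visible sub-folders, or an empty list when the folder is missing."""
    if not folder.is_dir():
        return []
    # Assumption: hidden folders (".git", ".idea") are never modules.
    return sorted(c.name for c in folder.iterdir() if c.is_dir() and not c.name.startswith("."))


def built_targets(workspace: Path, system: str) -> dict[str, list[str]]:
    """Hypothetical helper: what exists under modernized/ for each kind of build."""
    base = workspace / "modernized"
    uplifted = base / f"{system}-uplifted"
    return {
        "rewrite": _subdirs(base / system),
        # The uplift is one working copy; its units come from BASELINE.md, not from folders.
        "uplift": [uplifted.name] if uplifted.is_dir() else [],
        "reimagine": _subdirs(base / f"{system}-reimagined"),
    }
```

When all three lists are empty, nothing is built.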

## 2 — Which rules do the tests name?

For a rewrite or a reimagine, run `python3 "${CLAUDE_PLUGIN_ROOT}/scripts/trace_rules.py" $system --module <module>`. After step 3,
add `--results <the module's result folder>`; before step 3 nothing has run, so a named rule reads "named, not run". A rule counts
as tested only when a test that ran and passed backs it: either the id (`RULE-017`, or `rule017`) is in the name of a passing test
or of its class, or a test file names it on a line not marked skipped or pending and that file's class passed. A rule named only by
a skipped, pending or failing test is "named, not run", and a rule named only in the notes is "claimed": neither is tested. The pack
repeats this check: read the output to know the gaps, and do not fix them here.
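
A sketch of the name-based half of that classification, for orientation only: `trace_rules.py` decides. The helper names, the
`(class, test, outcome)` tuples, the outcome word `passed` and the label `not named` are the sketch's own,
and the second route (a test file naming the rule on an unskipped line) is left out.

```python
import re


def names_rule(text: str, number: str) -> bool:
    """True when text holds RULE-<number> or rule<number>."""
    # The lookahead stops rule 01 from matching inside rule017.
    return re.search(rf"(?:RULE-|rule){number}(?!\d)", text) is not None


def rule_status(number: str, results: list[tuple[str, str, str]], notes: str) -> str:
    """Hypothetical helper; results holds (class name, test name, outcome) per test."""
    outcomes = [
        outcome
        for class_name, test_name, outcome in results
        if names_rule(class_name, number) or names_rule(test_name, number)
    ]
    if "passed" in outcomes:
        return "tested"
    if outcomes:
        return "named, not run"  # only skipped, pending or failing tests name it
    if names_rule(notes, number):
        return "claimed"
    return "not named"  # the sketch's own label: neither a test nor the notes name it
```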

## 3 — Run the tests again from clean, and run your own canary

For each module (uplift: the units the baseline covers), first delete its build output and runner caches (`target/`, `build/`,
`bin/`, `obj/`, `__pycache__/`, `.pytest_cache/`, `.jqwik-database`, or use the stack's clean command when it works offline), then
run the **full** suite (uplift: the command `BASELINE.md` records; for Maven also pass `-Dmaven.test.failure.ignore=true`). Keep the
runner's JUnit-style XML where it can write it (Maven writes `target/surefire-reports`; `pytest --junitxml=<file>`;
`dotnet test --logger "junit;LogFilePath=<file>"` or `trx`; `jest-junit`; `gotestsum --junitfile <file>`), and keep the raw output
either way: `<test command> 2>&1 | tee analysis/$system/equivalence/<suite>.test-output.txt`.

The pack reads the XML or, failing that, the summary lines of Maven and Gradle, cargo, pytest, unittest, go test, dotnet test, jest,
vitest, ctest and phpunit. Only the XML lists each test, so only it can show that a rule's test ran; a log gives only counts. A
failure caused by this machine (a missing tool, a sandbox limit) is still a failure: say why in the suite `note`. If the toolchain
will not run here, record the suite with `"executed": 0` and a `note`: nothing executed is NOT PROVEN, not a pass.
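
A minimal sketch of the clean-then-run step. `clean` and `run_suite` are hypothetical helpers. They assume the build output sits
at the top of the module (a multi-module build needs `clean` per sub-module) and that `bin/` and `build/` hold no source.

```python
import shutil
import subprocess
from pathlib import Path

# Assumption: these live at the module's top level and contain only generated files.
TOP_LEVEL = ["target", "build", "bin", "obj", ".pytest_cache", ".jqwik-database"]


def clean(module: Path) -> None:
    """Delete build output and runner caches so the run starts from nothing."""
    # Collect every path before deleting, so the walk never sees a half-removed tree.
    doomed = [module / name for name in TOP_LEVEL] + list(module.rglob("__pycache__"))
    for path in doomed:
        if path.is_dir() and not path.is_symlink():
            shutil.rmtree(path)
        elif path.exists():
            path.unlink()


def run_suite(command: list[str], log: Path) -> int:
    """Run from the current folder, save stdout and stderr unaltered, return the exit code."""
    log.parent.mkdir(parents=True, exist_ok=True)
    with log.open("wb") as out:
        return subprocess.run(command, stdout=out, stderr=subprocess.STDOUT).returncode
```

Unlike the `tee` pipeline this does not echo to the terminal, but it returns the runner's own exit code, which a pipeline without
`pipefail` replaces with that of `tee`.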

**Canary.** Copy the module (with what it builds from, such as a parent POM) to a scratch folder outside `modernized/` and `analysis/`.
Break one line that matters (a rounding mode, a threshold by one, a comparison), run the tests that cover it (at least their class or
file) and keep that run's XML or raw log in `analysis/$system/equivalence/canary/<module>/`. The pack compares its failures with the
clean run's. A `Canary:` line in the notes is a claim; the pack does not count it.
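
A sketch of the canary under stated assumptions: all three helpers are hypothetical, the copy covers the module folder alone (copy
a parent POM yourself), and the results are JUnit-style XML without namespaces. It is not the pack's own comparison.

```python
import shutil
import tempfile
import xml.etree.ElementTree as ET
from pathlib import Path


def make_canary(module: Path, rel_file: str, old: str, new: str) -> Path:
    """Copy the module to a temp folder and change exactly one occurrence of old."""
    scratch = Path(tempfile.mkdtemp(prefix="canary-")) / module.name
    shutil.copytree(module, scratch)
    target = scratch / rel_file
    text = target.read_text(encoding="utf-8")
    if text.count(old) != 1:
        raise ValueError(f"expected exactly one match for {old!r}")
    target.write_text(text.replace(old, new), encoding="utf-8")
    return scratch


def failing_tests(folder: Path) -> set[str]:
    """Ids of the test cases that carry a <failure> or <error> element."""
    failed = set()
    for report in folder.rglob("*.xml"):
        for case in ET.parse(report).getroot().iter("testcase"):
            if case.find("failure") is not None or case.find("error") is not None:
                failed.add(f"{case.get('classname')}.{case.get('name')}")
    return failed


def caught_by(clean_results: Path, canary_results: Path) -> set[str]:
    """Tests that fail only after the break; an empty set means nothing noticed it."""
    return failing_tests(canary_results) - failing_tests(clean_results)
```

Subtracting the clean run's failures matters: a test that was already failing says nothing about the line you broke.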

**Uplift:** also run `python3 "${CLAUDE_PLUGIN_ROOT}/scripts/baseline_diff.py" analysis/$system/BASELINE.md --junit <results folder>`.
A test that pins the old version's behavior and fails on the new one is a difference, not a test bug, and tests the pilot added after
the baseline show as new failures (say so in the suite `note`). A person decides each one: fix the code, update the test, or approve
it in a `BASELINE.md` table headed "Approved differences" with the columns `| Test | Reason |`. You never edit or approve.
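
A read-only sketch of which failures still need that decision; `baseline_diff.py` remains the authority. It takes both runs as
per-test maps (`{"<test id>": "PASS"}`) and treats any outcome other than `PASS` as not passing. Both helpers are hypothetical.

```python
def approved_tests(baseline_md: str) -> set[str]:
    """First column of the table headed "Approved differences"."""
    approved, inside = set(), False
    for line in baseline_md.splitlines():
        if line.strip() and not line.startswith("|"):
            inside = "Approved differences" in line  # any other line of text ends the section
        elif inside and line.startswith("|"):
            cell = line.strip().strip("|").split("|")[0].strip().strip("`")
            # Skip the header row and the dashed separator row.
            if cell != "Test" and set(cell) - set("-: "):
                approved.add(cell)
    return approved


def open_differences(baseline: dict[str, str], current: dict[str, str], approved: set[str]) -> dict[str, str]:
    """Unapproved tests that do not pass now and either passed in the baseline or are not in it."""
    return {
        test: "differs from baseline" if test in baseline else "added after baseline"
        for test, outcome in current.items()
        if outcome != "PASS" and baseline.get(test, "PASS") == "PASS" and test not in approved
    }
```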

**Uplift: three more checks the pack makes by itself.**

1. *The baseline must be measured.* `BASELINE.md`'s numbers count only when a per-test result file (JUnit or `.trx` XML), a
   per-test JSON map (`{"<test id>": "PASS"}`) or a raw runner log with a summary line backs them, kept in
   `analysis/$system/baseline/` or named on a line of `BASELINE.md` that starts with `Recorded:` or `Machine-readable:`. A table
   typed by hand, or a file of bare counts, is only PARTLY PROVEN. If the old version's results were never saved, run its suite
   again from a scratch copy of `legacy/$system` and keep them now; never write them in by hand.
2. *Tests kept.* The pack walks the test files of `legacy/$system` and of the working copy and lists what was removed, added or
   changed: a removed file, or more than a quarter changed, is a gap for a person to review (weakened assertions cannot be
   detected, only that files changed).
3. *Deltas covered.* Every Behavioral-silent delta in `DELTA_CATALOG.md` needs a test in the working copy that names its site's
   file; if none does, the pack lists it (add a characterization test at that site).

## 4 — Judge equivalence again, then on inputs nobody used

Read any development generator or runner before you run it (some delete their own inputs or outputs). The inputs, the legacy outputs
and `cases.json` are the development cases: never touch them.
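
One way to confirm a runner left the development cases alone is to hash them before and after it runs. This is a sketch with
hypothetical helpers; which paths hold the inputs and the legacy outputs depends on the project.

```python
import hashlib
from pathlib import Path


def fingerprint(paths: list[Path]) -> dict[str, str]:
    """SHA-256 of every given file and of every file under every given folder."""
    digests = {}
    for path in paths:
        files = [path] if path.is_file() else [p for p in path.rglob("*") if p.is_file()]
        for file in files:
            digests[str(file)] = hashlib.sha256(file.read_bytes()).hexdigest()
    return digests


def touched(before: dict[str, str], after: dict[str, str]) -> list[str]:
    """Files from the first fingerprint that were changed or deleted since."""
    return sorted(path for path, digest in before.items() if after.get(path) != digest)
```

The hashes detect damage but cannot undo it, so reading the runner first still comes before running it.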

1. If `analysis/$system/equivalence/cases.json` exists, re-run the new side (its `new.command` names the script when one was
   recorded), then run `python3 "${CLAUDE_PLUGIN_ROOT}/scripts/compare.py" analysis/$system/equivalence/cases.json --out analysis/$system/EQUIVALENCE.json`.
   With several modules keep each module's `cases.json` and `fresh-cases.json` in `analysis/$system/equivalence/<module>/` and run
   `compare.py` on each; the pack judges the cases files itself, so `--out` only feeds the report.
2. **Fresh-input check.** Invent inputs that development did not use, so that **at least 10 remain** after the ones the legacy
   refuses are left out. Rewrite: read `cases.json`, `BUSINESS_RULES.md` and the notes' deliberate deviations (an input that hits one
   is a difference for a person to approve, not a defect). Uplift: no rules or cases exist, so read `DELTA_CATALOG.md`; for a library
   an input is one call with one argument set, saved as one output per call or per site. Take the edge cases the rules or deltas
   mention and add boundaries (zero, one either side of a threshold, the largest size), empty and huge values, unusual order.
   **Malformed records** (a field that breaks the input's own format: blanks or letters in a numeric field, a stray tab, a wrong
   length, a blank line) are open-ended: every round can invent new ones, and the old system tolerates each in its own odd way. Read
   `analysis/$system/INTENT.md` ("What must stay true"). Try malformed records only when it says behavior must match exactly,
   quirks included, or when there is no `INTENT.md`; otherwise keep the fresh inputs to records that are valid for the input's format,
   and add one line to `leftOut` saying malformed records were not tried and why, so a person sees where the check stops.
3. Run the legacy and the new code on each (uplift: the old and the new runtime, same driver and flags, never while the suite runs,
   the old side built from a scratch copy of `legacy/$system`, never inside it). If a runner only loops over the development cases,
   call its single-case script or copy it into `fresh/`. Write only under `analysis/$system/equivalence/fresh/`, plus
   `fresh-cases.json` and `FRESH_EQUIVALENCE.json` beside it. Save the real outputs (records, reports, responses, not just a status
   line) in `fresh/legacy/<id>/` and `fresh/new/<id>/` and list them in `analysis/$system/equivalence/fresh-cases.json` (paths relative to
   that file's folder; schema at the top of `compare.py`; `input` groups the outputs of one run and only the pack reads it):
   `{"cases": [{"id": "F01-out", "input": "F01", "title": "…", "legacy": "fresh/legacy/F01/out.txt", "new": "fresh/new/F01/out.txt", "mask": [...]}]}`.
   An input counts only when it has a non-empty output that differs from every development output (status lines such as COMPLETED
   repeat by nature and do not count). Then run
   `python3 "${CLAUDE_PLUGIN_ROOT}/scripts/compare.py" analysis/$system/equivalence/fresh-cases.json --out analysis/$system/equivalence/FRESH_EQUIVALENCE.json`.
4. Mask only what legitimately varies (one regex beats a list of byte ranges) and say why; text a runtime generates (an exception
   message) is not product output: print only its class or mask it. Any other difference is a finding: report it, never hand-edit an
   output. If a side legitimately writes no file, save an empty one so a person can approve the difference. If the legacy refuses an
   input, find out why (run its loader by hand), leave it out and list it in `leftOut` with the reason. On a re-run keep
   `fresh-cases.json` and any `approvedDifference` a person added; add new inputs. **If the legacy cannot run here, say so plainly:**
   the proof is then trace-based and the verdict cannot be PROVEN.
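
A sketch for estimating whether 10 fresh inputs remain and for trying a mask regex before recording it; the pack does the real
count, and the `mask` schema is the one in `compare.py`. The helper names, the status-line set and comparing the legacy side's raw
bytes are assumptions.

```python
import json
import re
from pathlib import Path

STATUS_LINES = {b"COMPLETED"}  # assumption: extend with the system's own status lines


def counted_inputs(cases_file: Path, dev_outputs: list[Path]) -> set[str]:
    """Inputs with at least one non-empty output unlike every development output."""
    seen = {path.read_bytes() for path in dev_outputs}
    counted = set()
    for case in json.loads(cases_file.read_text(encoding="utf-8"))["cases"]:
        # Paths in the cases file are relative to that file's folder.
        data = (cases_file.parent / case["legacy"]).read_bytes()
        body = data.strip()
        if body and body not in STATUS_LINES and data not in seen:
            counted.add(case["input"])
    return counted


def same_after_mask(legacy: str, new: str, pattern: str) -> bool:
    """True when the two outputs match once every regex hit is replaced by a placeholder."""
    return re.sub(pattern, "<masked>", legacy) == re.sub(pattern, "<masked>", new)
```

Counting by `input` rather than by `id` keeps one run with several output files from counting more than once.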

## 5 — Record it and write the proof pack

The pack checks by itself that `legacy/` is untouched (file times against `PREFLIGHT.md`; no version-control tool is run) and lists the
brief's unticked §7 questions and exit criteria; a person decides those, so never tick one. Write
`analysis/$system/equivalence/test-runs.json` once, from what you did in steps 3 and 4 (paths and words only):

```json
{ "date": "YYYY-MM-DD",
  "legacy": { "ran": true, "how": "one line: how the legacy runs here", "why": "" },
  "leftOut": [ "F17: the legacy loader refused it (duplicate keys)" ],
  "suites": [ { "module": "<module>", "name": "unit tests", "command": "<the exact command>",
                "junit": ["<the result folder: modernized/$system/<module>/target/surefire-reports, or for an uplift modernized/$system-uplifted/<unit>/target/surefire-reports>"],
                "log": ["analysis/$system/equivalence/unit.test-output.txt"], "skippedReason": "", "note": "" } ],
  "canaries": [ { "module": "<module>", "change": "<what you broke>",
                 "junit": ["analysis/$system/equivalence/canary/<module>"], "log": [] } ] }
```

`module` is the folder name under `modernized/$system/` (an uplift's suites and canaries may name a unit). Give `junit` or `log` for
every suite and canary: a file the pack cannot parse is no evidence. `legacy.ran` is `false`, with `why`, when the legacy cannot run
here. `note` is for anything a reader needs, cause first, under 250 characters.

Then run `python3 "${CLAUDE_PLUGIN_ROOT}/scripts/proof_pack.py" $system $module` (omit `$module` for all modules). It writes
`analysis/$system/VERIFICATION.md` and `VERIFICATION.json`; exit code 1 means only "not PROVEN". Show the user the verdict per module,
the reasons word for word, the P0 rule table (for a rewrite), any folder listed as test tooling (not judged), **what this does not
prove**, and the blank sign-off block. Do not soften a reason or change a verdict; if you think a rule is wrong, say so and leave the
file as it is.
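
A sketch of a sanity check on `test-runs.json` before `proof_pack.py` reads it. `problems` is a hypothetical helper that checks only
the field rules of this section; it reads evidence paths relative to the workspace root, as in the example above.

```python
import json
from pathlib import Path


def problems(runs_file: Path, workspace: Path) -> list[str]:
    """Hypothetical helper: list field mistakes; it neither counts tests nor judges them."""
    runs = json.loads(runs_file.read_text(encoding="utf-8"))
    found = []
    if not runs["legacy"]["ran"] and not runs["legacy"].get("why"):
        found.append("legacy.ran is false but why is empty")
    for kind in ("suites", "canaries"):
        for index, entry in enumerate(runs.get(kind, [])):
            label = f"{kind}[{index}]"
            evidence = entry.get("junit", []) + entry.get("log", [])
            if not evidence:
                found.append(f"{label}: no junit or log")
            found += [f"{label}: missing {rel}" for rel in evidence if not (workspace / rel).exists()]
            if len(entry.get("note", "")) >= 250:
                found.append(f"{label}: note is 250 characters or longer")
    return found
```

An empty list means only that the fields are filled in and the paths exist; whether a file parses is still the pack's call.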

## Finish

Refresh the report (`python3 "${CLAUDE_PLUGIN_ROOT}/scripts/build_report.py" $system`, a convenience: if it fails or `python3` is
missing, say so in one line and carry on), then name the next step.

**PARTLY PROVEN or NOT PROVEN:** turn each reason, in order, into a command.

- *A failure caused by this machine:* run the suite where the tool works (a terminal outside the sandbox, or CI), then run this
  command again.
- *A difference the notes call intended:* a person records it (once per input with `"approvedInputs": {"F23": "why"}` at the top of
  `fresh-cases.json`, or `approvedDifference` in one case, or the table in `BASELINE.md`); you never do.
- *P0 rules "named, not run" or named by no test:* the test that pins each one must run and pass (write or enable it, and keep its
  result file); adding an id or dropping a skip marker without that proves nothing. Then run this command again.
- *Any other failing test or difference:* `/code-modernization:modernize-transform $system <module>`, or for an uplift
  `/code-modernization:modernize-uplift $system` (also for a baseline typed by hand, which is measured again in its Step 4, and for a
  silent delta no test names, which gets a characterization test there).
- *Removed or changed test files:* a person's review, never yours to undo.

**PROVEN:** it is evidence, not approval. A named person signs `analysis/$system/VERIFICATION.md`; then comes the brief's next module,
or `/code-modernization:modernize-harden $system`.
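
To tell a person which fresh-input differences still wait for their decision, a read-only sketch can apply the two approval routes
in `fresh-cases.json`. `awaiting_approval` is hypothetical; it takes the ids of the differing cases as input.

```python
def awaiting_approval(fresh_cases: dict, differing_ids: set[str]) -> list[str]:
    """Hypothetical helper: differing case ids that no person has approved yet. Writes nothing."""
    approved_inputs = fresh_cases.get("approvedInputs", {})
    return sorted(
        case["id"]
        for case in fresh_cases["cases"]
        if case["id"] in differing_ids
        # An approved input covers every output of that run.
        and case.get("input") not in approved_inputs
        # A person can also record approvedDifference in this one case.
        and "approvedDifference" not in case
    )
```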
