# Live progress pane (early access)

While the commands run, the plugin can draw a live pane beside the transcript, for a system in any language: a map of the
code, the steps done, each module and how far it has come, and the next command to run. It is built on Claude Code's
function hooks, which are early access and off by default. Turn them on with this environment-variable flag:

```sh
CLAUDE_CODE_ENABLE_FUNCTION_HOOKS=1 claude
```

![About twelve seconds of the pane while the verify command runs on a COBOL system: agents read the code and the tiles they touch light up, then the module's verdict appears and the next step changes](../assets/media/pane-live.gif)

*The agent activity in this recording is scripted for the illustration, so its timing is illustrative. The workspace is a finished run of the plugin on AWS CardDemo, and the verdict it ends on is the one the plugin's proof script wrote for that run.*

Without the flag nothing changes: the commands, agents and workflows behave the same and the pane never loads. Everything
the pane shows is read from the files the commands write under `analysis/<system>/` and `modernized/<system>/`, and from the
legacy code itself. Nothing is guessed by a model, and a fact that is not on disk is shown as missing. The pane has been run
on Claude Code 2.1.280, and its tests run on the engine's own test kit (`claude plugin test .`); the hooks are written against
a feature that may change between releases.

The pictures on this page are the pane's own drawing, taken from finished runs of the plugin on open-source code (AWS CardDemo,
a COBOL credit-card system, and Eclipse Jetty, a Java web server). Where a picture shows something typed or scripted for it,
the line under the picture says so.

## What you see

<picture>
  <source media="(prefers-color-scheme: light)" srcset="../assets/media/pane-rewrite-light.png">
  <img alt="The pane for a COBOL rewrite: the system and its steps, the map of the code with the reviewed module's tile green and marked as proven, the phases of the plan, the built module with its PROVEN chip, the next command, and what needs attention" src="../assets/media/pane-rewrite.png">
</picture>

From the top: the system and the way it is being modernized, the steps done, what the code is made of and how much of it is
done, the map, the phases of the plan, the modules built so far, the **Next** command with its buttons, what needs
attention, and what Claude is doing right now (**Session**).

- **The map.** One tile per module, sized by its lines of code and grouped by business area (or by directory, when no map has
  been made yet). A tile's colour says how far its module has come; the legend under the map names the colours in use.
  A tile lights up for a few seconds when Claude or one of its agents reads it (blue) or writes to it (yellow), so you can
  watch a fan-out move across the system.
- **Any language.** The pane does not parse any source language itself. The map comes from `topology.json` once
  `/code-modernization:modernize-map` has run. Until then it is read off the legacy tree: one tile per build module where the
  tree has build files (Maven, Gradle, npm, .NET projects, Go, Cargo, Python packages, Composer and more), one per source
  file for a tree without them, and one per directory for a tree too big for that. The header names the languages by their
  share of the code and says how many units were found.
- **Any way of working.** The pane follows whichever way of working has the newest files: a **rewrite** (map, rules, brief,
  transform), a same-stack **uplift** (delta catalog, baseline, playbook, working copy) or a **reimagine** (spec,
  architecture, services). Each has its own steps, its own next command and its own words. Set `track` to pin one.

  <picture>
    <source media="(prefers-color-scheme: light)" srcset="../assets/media/pane-uplift-light.png">
    <img alt="The pane for a Java 8 to 17 uplift at the pilot stage: the first module matches its baseline and is green, the others are not migrated" src="../assets/media/pane-uplift.png">
  </picture>

  In an uplift a module is compared with the baseline (what the tests did on the old runtime): *matches baseline* means every
  test that passed there still passes and none is missing; *worse than baseline* means more failures than the baseline had.
  Failures the baseline already had do not count as worse.
- **Any test runner.** A module's tests come from the reports it left (JUnit XML in the usual places, Visual Studio `.trx`, or
  `.modernize/test-report.json`) and, where a runner leaves none, from a test command run in the module's directory during
  the session (Maven, Gradle, pytest, Jest, dotnet, go, cargo, rspec, phpunit and more).
- **A verdict on every built module.** Once `/code-modernization:modernize-verify` has run, each built module carries one chip
  in the module list and one mark on its tile: `PROVEN`, `PARTLY PROVEN` or `NOT PROVEN`, as
  `analysis/<system>/VERIFICATION.json` says. A built module that has not been checked reads `not verified yet`; one whose
  notes or test reports changed after its check reads `changed since verified`. For such a module the next step is the verify
  command, before the next module is started. A `NOT PROVEN` or `PARTLY PROVEN` module shows its first reason in one line.
  The pane only shows the verdicts: a script computes them, and a verdict that is not exactly one of the three is ignored.
  An uplift has one verdict, for the whole upgrade.
- **Next.** One command, with the reason it comes next, and a **put in prompt** button that types it into the prompt box for
  you. The button never runs the command: a person presses Enter. In a workspace nobody has started, the next step is the
  front door, `/code-modernization:modernize <name>`, which asks what you want to do and gives the first step. While the brief
  is unsigned, the next step is a **sign the brief** button.
- **Colours for a light or a dark terminal.** Text is drawn in Claude Code's own theme colours, which follow your theme, and
  the map's tiles are mid-tones that show on either background.
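
The baseline comparison and the verdict chip in this list can be sketched as three small functions. This is a minimal sketch,
not the pane's code: the function names and the data shapes are assumptions.

```ts
// Hypothetical shape: test name -> outcome. The real report formats differ.
type Results = Record<string, "pass" | "fail">;

function worseThanBaseline(baseline: Results, current: Results): boolean {
  const failures = (r: Results) => Object.values(r).filter((o) => o === "fail").length;
  return failures(current) > failures(baseline);
}

function matchesBaseline(baseline: Results, current: Results): boolean {
  // Every baseline test is still present, and every one that passed still passes.
  return Object.entries(baseline).every(
    ([test, was]) => test in current && (was === "fail" || current[test] === "pass"),
  );
}

const VERDICTS = ["PROVEN", "PARTLY PROVEN", "NOT PROVEN"];

// Hypothetical shape: the verdict text and when the check ran, in milliseconds.
interface Check {
  verdict: string;
  at: number;
}

function chipFor(check: Check | undefined, lastChanged: number): string | undefined {
  if (!check) return "not verified yet";
  // A verdict that is not exactly one of the three words is ignored.
  if (!VERDICTS.includes(check.verdict)) return undefined;
  return lastChanged > check.at ? "changed since verified" : check.verdict;
}
```

Counting failures on both sides is what keeps a test that already failed on the old runtime from making a module look worse.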

### Hide it, show it

The pane opens by itself under the fullscreen layout, on a terminal at least 144 columns wide, once the workspace has an
`analysis/` directory. The **hide** button at the top closes it. Whenever the pane is not on screen (hidden, or held back
because the terminal is narrower than 144 columns), one row above the prompt says where the workspace stands and holds a
**show pane** button; pressing it opens the pane at any width.

![The one-row bar that stands where a hidden pane was: a summary of where the workspace stands and a show pane button, above the prompt](../assets/media/pane-hidden-bar.png)

*The rules and the prompt mark around the bar are drawn for the picture; the bar is the pane's.*

`/modernize-panel` shows or hides the pane from the keyboard, and also shows it for a legacy tree not yet analysed. In a
workspace with nothing to show the pane says so and names the one command to type, `/code-modernization:modernize`. Set
`panel` to `command` to have the pane open only on request, or `off` for no pane and no bar.
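
Taken together, these rules amount to one decision about what to draw. A minimal sketch for a workspace that has an
`analysis/` directory, with the hypothetical names `PaneState` and `whatToDraw`:

```ts
// Hypothetical state; the pane's own state may be shaped differently.
interface PaneState {
  panel: "auto" | "command" | "off"; // the panel option
  fullscreen: boolean;
  columns: number;
  lastChoice: "show" | "hide" | "none"; // the last button or /modernize-panel request
}

function whatToDraw(s: PaneState): "pane" | "bar" | "nothing" {
  if (s.panel === "off") return "nothing";
  // An explicit request opens the pane at any width.
  if (s.lastChoice === "show") return "pane";
  const opensByItself =
    s.panel === "auto" && s.fullscreen && s.columns >= 144 && s.lastChoice !== "hide";
  if (opensByItself) return "pane";
  // The pane is not on screen, so the bar stands above the prompt.
  return "bar";
}
```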

## X-ray reads

![The session block after Claude read a legacy file: the read is listed with the number of rules that cite the file, and a count of reads that carried notes from the analysis](../assets/media/pane-xray.png)

*The session activity in this picture is scripted for the illustration.*

When Claude reads a file in the system's code (`legacy/<system>/`, followed through a symlink), what the analysis already
established about that file is attached as context only the model sees: the map's callers, callees and data stores, the
business flows through it, the rules in `BUSINESS_RULES.md` that cite it (narrowed to the lines just read when only part of
the file was read), any rule a reviewer disputed, and whether it has already been transformed. In an uplift the context
carries the module's baseline (what fails on the source runtime is part of the oracle, so it is reproduced, not fixed), where
the module stands in the working copy, and the deltas the catalog cites the file under. The model stops re-deriving what three
stages already worked out, and stops calling code dead when the map knows it is reached. When a read fails because a cited
path was resolved from the workspace root, the model is told where the file is under the legacy root. The pane lists each
such read with a short note.
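
Narrowing the rules to the lines just read can be done with a range-overlap test. A minimal sketch, assuming each citation
has already been parsed into a file and an inclusive line range; the type and function names are hypothetical.

```ts
// Hypothetical shapes; both ends of a range are inclusive.
interface LineRange {
  from: number;
  to: number;
}
interface Citation extends LineRange {
  ruleId: string;
  file: string;
}

function rulesForRead(citations: Citation[], file: string, read?: LineRange): string[] {
  const hits = citations.filter(
    // No range means the whole file was read; otherwise keep citations that overlap the range.
    (c) => c.file === file && (!read || (c.from <= read.to && read.from <= c.to)),
  );
  // A rule can cite the same file more than once, so list each id a single time.
  return Array.from(new Set(hits.map((c) => c.ruleId)));
}
```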

## A review deck for business rules

![A rule card in the review deck: the rule, its citation, Given / When / Then, the suspected defect, the reviewer's verdict and note, and the keys](../assets/media/pane-review-deck.png)

*The reviewer's note and the verdicts on this card are samples typed for the picture.*

`/modernize-review-pane [flagged|p0|all] [filter]` pages through rule cards in the band above the prompt: the rule, its citation,
Given / When / Then, the suspected defect, the question for an SME, and, once a rule has a verdict, the verdict and the
reviewer's note. From an empty prompt: `1` confirms, `2` marks the rule wrong, `3` sends it to discussion, `4` goes back,
`5` skips, `6` shows the cited legacy lines, `7` takes a verdict back and `0` closes the deck.
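
The keys can be read as a small state machine. A minimal sketch with hypothetical names (`Deck` and `press`):

```ts
type Verdict = "confirmed" | "wrong" | "discuss";

// Hypothetical deck state; verdicts are keyed by card position.
interface Deck {
  at: number;
  total: number;
  verdicts: Record<number, Verdict>;
  showLines: boolean;
  open: boolean;
}

function press(deck: Deck, key: string, promptText: string): Deck {
  if (promptText !== "") return deck; // digits are hotkeys only from an empty prompt
  // Keep this sketch's index inside the list of cards.
  const move = (by: number) => Math.min(Math.max(deck.at + by, 0), deck.total - 1);
  const record = (v: Verdict): Deck => ({ ...deck, verdicts: { ...deck.verdicts, [deck.at]: v } });
  switch (key) {
    case "1": return record("confirmed");
    case "2": return record("wrong");
    case "3": return record("discuss");
    case "4": return { ...deck, at: move(-1) };
    case "5": return { ...deck, at: move(1) };
    case "6": return { ...deck, showLines: true };
    case "7": {
      const verdicts = { ...deck.verdicts };
      delete verdicts[deck.at]; // take back the current card's verdict
      return { ...deck, verdicts };
    }
    case "0": return { ...deck, open: false };
    default: return deck;
  }
}
```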

Verdicts go to `analysis/<system>/RULE_REVIEWS.json` and a readable `RULE_REVIEWS.md` (`Rule | Verdict | When | Title |
Note`); the agent-written `BUSINESS_RULES.md` is never edited. **The plugin's own command
`/code-modernization:modernize-review <system> [flagged|p0|all]` writes the same two files** for people without the pane: it
asks the same questions in pop-ups and can keep a reviewer's own words as a `note`. The deck shows the note on the card, keeps
it when it records a new verdict, and reads the file again before it writes, so what the command recorded meanwhile is not
lost. A rule marked wrong is not used as a test oracle, and a high-priority rule under discussion stops the build commands
until it is settled; the pane lists both under **Attention**, and later x-ray notes mention them.
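
Reading the file again before writing, and keeping the `note`, could look like the minimal sketch here. The entries of
`RULE_REVIEWS.json` are keyed by rule id, with `verdict`, `at`, `title` and an optional `note`; the `ReviewFile` interface is
an assumption made for illustration.

```ts
// One entry of RULE_REVIEWS.json: rule id -> review.
interface Review {
  verdict: string;
  at: string;
  title: string;
  note?: string;
}

// Hypothetical stand-in for whatever reads and writes the file's entries.
interface ReviewFile {
  read(): Record<string, Review>;
  write(reviews: Record<string, Review>): void;
}

function recordVerdict(file: ReviewFile, ruleId: string, title: string, verdict: string, at: string): void {
  // Read at write time, so entries recorded since the deck opened are kept.
  const reviews = file.read();
  // Spread the old entry first: the note survives, the verdict and time are replaced.
  reviews[ruleId] = { ...reviews[ruleId], verdict, at, title };
  file.write(reviews);
}
```

Only the one entry is replaced, so a verdict the command recorded for another rule is written back unchanged.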

## A sign-off dialog

![The sign-off dialog: who approves, whether the approval covers Phase 1 only or the full plan, and the sign and cancel buttons](../assets/media/pane-sign.png)

*The approver's name is a sample typed for the picture.*

`/modernize-sign [name, role]`, or the **sign the brief** button, fills in the brief's approval block: who, when, and whether
it covers Phase 1 or the full plan. It changes nothing else in the file.
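
One way to fill in a block and leave the rest of a file alone is to rewrite only the matching lines. A
minimal sketch: the name `signBrief` is an assumption.

```ts
function signBrief(brief: string, who: string, when: string, covers: "Phase 1 only" | "Full plan"): string {
  return brief
    .split("\n")
    .map((line) => {
      // The two lines of the brief's approval block.
      if (line.startsWith("Approved by:")) return `Approved by: ${who}  Date: ${when}`;
      if (line.startsWith("Approval covers:")) return `Approval covers: ${covers}`;
      // Lines without a known label pass through untouched.
      return line;
    })
    .join("\n");
}
```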

## A fleet view

![A fan-out in progress: the map lit where agents are reading, and under Attention the shared failure four agents hit](../assets/media/pane-fleet.png)

*The agent activity in this picture is scripted for the illustration.*

Every agent loop that makes a tool call is counted, including a workflow's agents, which the engine does not list by name.
The pane shows how many are active, how many are done, and what the most recent are doing. When agents fail the same way
(ignoring paths, numbers and quoted values, and merging one cause that different commands word differently), the pane lists
the failure with an example of what the failing calls were aimed at. The transcript mentions it once it is a pattern for a
fleet that size (three agents, or one in twenty), and once more if it spreads fivefold: one cause across agents belongs in the
playbook, not in each agent. A bare exit code or a malformed call is not a cause and is not counted as one.
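
A minimal sketch of grouping failures. The function name and regular expressions are
hypothetical. Merging differently worded messages for one cause is left out.

```ts
// Hypothetical patterns: replace the parts that vary between agents with placeholders.
function signature(message: string): string {
  return message
    .replace(/"[^"]*"|'[^']*'/g, "{value}") // quoted values
    .replace(/[\w.-]*(?:\/[\w.-]+)+/g, "{path}") // slash-separated paths
    .replace(/\d+/g, "{n}"); // remaining numbers
}
```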

## Buttons

| Button | What it does |
|---|---|
| **put in prompt** | Puts the step under **Next** in the prompt box. It never runs it: a person presses Enter. |
| **sign the brief** | Shown while the brief is unsigned: opens the sign-off dialog. |
| **review rules** | Opens the rule review deck. |
| **stop the run** | Shown while agents are working: interrupts the turn. |
| **hide** / **show pane** | Closes the pane / brings it back. |
| **system 1/2** | Shown when the workspace holds more than one system: follows the next one. |

There is no refresh button: the pane reads the files again by itself after a command writes, when a turn ends, and every 20
seconds while idle.

## Pane commands

| Command | What it does |
|---|---|
| `/modernize-panel [open\|close\|json]` | Show or hide the pane (the same switch as its **hide** and **show pane** buttons); `json` prints the reading it draws from. |
| `/modernize-review-pane [flagged\|p0\|all] [filter]` | The review deck. `flagged` (default) is the P0 rules with a defect, an SME note or less than High confidence. The filter matches an id, a domain, a title or a cited file. Not the same as `/code-modernization:modernize-review`, the plugin command that asks in pop-ups and works without the pane. |
| `/modernize-sign [name, role]` | Sign the brief's approval block. |
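
The deck's three modes and its filter can be sketched as one selection. The `RuleCard` fields and the name `selectCards`
are assumptions; how the filter text is compared is left to the `matches` argument.

```ts
// Hypothetical card shape.
interface RuleCard {
  id: string;
  domain: string;
  title: string;
  citedFiles: string[];
  priority: string; // for example "P0"
  confidence: "High" | "Medium" | "Low";
  defect?: string;
  smeNote?: string;
}

function selectCards(
  cards: RuleCard[],
  mode: "flagged" | "p0" | "all" = "flagged",
  matches: (field: string) => boolean = () => true,
): RuleCard[] {
  return cards.filter((c) => {
    // Both p0 and flagged keep only P0 rules.
    if (mode !== "all" && c.priority !== "P0") return false;
    // flagged also needs a defect, an SME note or less than High confidence.
    if (mode === "flagged" && !c.defect && !c.smeNote && c.confidence === "High") return false;
    // The filter matches an id, a domain, a title or a cited file.
    return [c.id, c.domain, c.title, ...c.citedFiles].some(matches);
  });
}
```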

## Pane options

Set in `/config`, or under `pluginConfigs` in settings.

| Option | Default | What it does |
|---|---|---|
| `system` | first under `analysis/`, else under `legacy/` | The system to follow (a name of letters, digits, `-` and `_`). |
| `track` | `auto` | `auto` follows whichever way the commands are working on the system; `transform`, `uplift` or `reimagine` pins one. |
| `panel` | `auto` | `auto` opens the pane by itself and draws the show bar while it is hidden; `command` opens it only when the button or `/modernize-panel` asks; `off` neither opens it nor draws the bar. |
| `xray` | on | Attach analysis context to legacy reads. |
| `commandPrefix` | `/code-modernization:modernize-` | How the pane writes the plugin's commands. |
| `legacyDir` | `legacy` | The read-only tree. |
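
The defaults for `system` and `track` depend on what is on disk. A minimal sketch with hypothetical function names:

```ts
type Track = "transform" | "uplift" | "reimagine";

// analysed and legacy are the directory names under analysis/ and legacy/.
function pickSystem(option: string | undefined, analysed: string[], legacy: string[]): string | undefined {
  if (option !== undefined) return option;
  return analysed[0] ?? legacy[0];
}

// newest holds the modification time of each track's newest file, where it has one.
function pickTrack(option: Track | "auto", newest: Partial<Record<Track, number>>): Track | undefined {
  if (option !== "auto") return option; // a pinned track always wins
  const tracks: Track[] = ["transform", "uplift", "reimagine"];
  // auto follows the track whose files are newest.
  return tracks.filter((t) => newest[t] !== undefined).sort((a, b) => newest[b]! - newest[a]!)[0];
}
```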

## Pane keys

Hotkeys work in the band above the prompt (the review deck's digits, from an empty prompt). To press one of the pane's
buttons, click it, or press `ctrl+x tab` to give the pane the keyboard, then use Tab and Enter. Where the terminal is tall
enough, the pane prints this as a hint under its buttons.

## What the pane does not do

- An uplift's changed modules are found by comparing the working copy with the legacy tree by file name and size, using only
  the file API: the pane runs no program inside either tree. That comparison misses an edit that keeps a file exactly the same
  size, but a test run in the module, or a write during the session, shows it.
- Sizes are in lines where the map gave them and in bytes of source where the units were read off the tree; a single file
  counts for at most 400 KB, so a binary in a test folder does not dominate a system's size.
- It never runs a command by itself. The **put in prompt** button puts the command in the prompt box; a person presses Enter.
- It does not call a model. The brief's phases and approval are read by pattern from the file, and the verdicts from
  `VERIFICATION.json` as its script wrote them; what cannot be read that way is shown as unknown, not guessed.
- It only watches. It does not block or rewrite any edit or command; the workspace's own permission rules
  (`Edit(/legacy/**)` denied, see "Set it up so it runs smoothly" in the plugin README) are what keep the source read-only.
- The cut-over console (live legacy-versus-modern traffic diff with automatic fallback) and approvals from a phone are not
  built: both need an environment this repository cannot test.
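
The name-and-size comparison and the per-file size cap in this list can be sketched as follows. The function names and the
path-to-size shape are assumptions.

```ts
// Hypothetical shape: path relative to the tree's root -> size in bytes.
type Sizes = Record<string, number>;

function changedFiles(legacy: Sizes, working: Sizes): string[] {
  const paths = new Set([...Object.keys(legacy), ...Object.keys(working)]);
  // A file missing on one side has an undefined size, so additions and removals count as changes.
  return Array.from(paths).filter((p) => legacy[p] !== working[p]).sort();
}

// maxFileBytes is the 400 KB cap, in bytes.
function unitBytes(sizes: Sizes, maxFileBytes: number): number {
  // Cap each file so one large binary cannot dominate the total.
  return Object.values(sizes).reduce((sum, bytes) => sum + Math.min(bytes, maxFileBytes), 0);
}
```

Because only sizes are compared, `changedFiles` returns nothing for a file whose content changed but whose length did not.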

## Working on the pane

Start at `hooks/register.ts`, the pane's module: it binds the engine at `session.start` and wires the hooks, and
everything it calls is a plain function under `hooks/`. `claude plugin test .` runs the tests in `tests/` (parsers, layout,
estates in eight stacks, and the hooks through the engine's own `$`); `tsc -p .` typechecks them against the
declaration file that `/plugin-types` writes into `.claude/types/`.
